# Actions Specification (v2)

## Overview

Actions are **highly specific, executable operations** that users trigger with one click in the chat interface. Each action is tailored to the user's actual workflow, vendors, customers, and business processes.

Examples:
- ✅ "Send payment reminder to ACME Corp for Invoice #2024-001 (15 days overdue)"
- ✅ "Forward bug reports to engineering team with priority assessment"
- ✅ "Archive newsletters from TechCrunch, Morning Brew, and Hacker News older than 30 days"
- ❌ "Send email" (too generic)
- ❌ "Archive emails" (too generic)

Actions use a **hybrid template + instantiation model**: templates define user-specific patterns with handler functions, and the chat agent instantiates them with precise parameters during conversation.
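
A minimal sketch of that split, assuming trimmed-down shapes and a synchronous handler that only returns a string. `MiniTemplate`, `MiniInstance`, `templatesById`, and `runInstance` are hypothetical names used only for this illustration.

```typescript
// Hypothetical, simplified shapes (assumption: synchronous handler, string params).
interface MiniTemplate {
  id: string;
  handler: (params: Record<string, string>) => string;
}

interface MiniInstance {
  templateId: string;
  label: string;
  params: Record<string, string>;
}

// The template is written once and holds the logic.
const reminderTemplate: MiniTemplate = {
  id: "send_payment_reminder_acme",
  handler: params => `Reminder for ${params.invoiceNumber} (${params.amount})`
};

const templatesById = new Map<string, MiniTemplate>([
  [reminderTemplate.id, reminderTemplate]
]);

// The instance is created per conversation and holds only data.
const reminderInstance: MiniInstance = {
  templateId: "send_payment_reminder_acme",
  label: "Send payment reminder to ACME Corp for Invoice #2024-001",
  params: { invoiceNumber: "INV-2024-001", amount: "$5,000" }
};

// Hypothetical helper: resolve the template, then pass it the instance's params.
function runInstance(instance: MiniInstance): string {
  const template = templatesById.get(instance.templateId);
  if (!template) {
    throw new Error(`Template "${instance.templateId}" not found`);
  }
  return template.handler(instance.params);
}

console.log(runInstance(reminderInstance)); // Reminder for INV-2024-001 ($5,000)
```

Because an instance is plain data, it can be serialized and sent to the client, while the handler code stays on the server.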

## Core Principles

- **User-Specific**: Templates are tailored to the user's own workflows rather than to generic operations
- **Highly Contextual**: Actions name the exact people, amounts, and items involved (e.g., "Send payment reminder to ACME Corp for Invoice #2024-001", not "Send email")
- **One-Click Execution**: Clicking an action runs its handler immediately, with all parameters pre-filled
- **Template-Based**: The agent instantiates user-specific templates with precise parameters
- **Full Capabilities**: Handlers have access to email operations, AI calls, and external APIs
- **Fully Logged**: Every execution is recorded for auditing and debugging

## Architecture

### Directory Structure

```
agent/custom_scripts/
├── actions/
│   ├── send-payment-reminder-to-acme.ts          # Send payment reminder to ACME Corp
│   ├── archive-old-newsletters.ts                # Archive newsletters older than 30 days
│   ├── forward-bugs-to-engineering.ts            # Forward bug reports to engineering team
│   ├── summarize-weekly-updates-from-ceo.ts      # Summarize CEO's weekly updates
│   └── label-urgent-customer-support.ts          # Label urgent customer support emails
├── types.ts                                      # Shared type definitions
└── .logs/
    └── actions/                                  # Action execution logs (JSONL)
```

### Template File Structure

Each action template exports:
1. **`config`** - Template metadata and parameter schema
2. **`handler`** - Async function that executes the action

```typescript
// agent/custom_scripts/actions/example-action.ts
import type { ActionTemplate, ActionContext, ActionResult } from "../types";

export const config: ActionTemplate = {
  id: "example_action",
  name: "Example Action Template",
  description: "What this template does",
  icon: "🚀",
  parameterSchema: {
    // JSON schema for required parameters
    type: "object",
    properties: {
      recipient: { type: "string", description: "Email recipient" },
      subject: { type: "string", description: "Email subject" }
    },
    required: ["recipient"]
  }
};

export async function handler(
  params: Record<string, any>,
  context: ActionContext
): Promise<ActionResult> {
  // Execute action logic using context methods
  // Return structured result

  return {
    success: true,
    message: "Action completed successfully",
    data: { /* optional structured data */ }
  };
}
```

## Type Definitions

```typescript
// agent/custom_scripts/types.ts

/**
 * Action Template Definition
 * Defines a reusable action pattern that can be instantiated with parameters
 */
export interface ActionTemplate {
  // Unique identifier for this action template
  id: string;

  // Human-readable name
  name: string;

  // Description of what this template does
  description: string;

  // Optional emoji or icon
  icon?: string;

  // JSON Schema defining required/optional parameters
  parameterSchema: {
    type: "object";
    properties: Record<string, {
      type: string;
      description: string;
      enum?: string[];
      default?: any;
    }>;
    required?: string[];
  };
}

/**
 * Action Instance
 * Created by agent during conversation by providing parameters to a template
 */
export interface ActionInstance {
  // Unique ID for this specific action instance
  instanceId: string;

  // Reference to template ID
  templateId: string;

  // Label shown on button (generated by agent)
  label: string;

  // Optional description (more context)
  description?: string;

  // Parameters to pass to handler
  params: Record<string, any>;

  // Button styling
  style?: "primary" | "secondary" | "danger";

  // Session ID this action belongs to
  sessionId: string;

  // Timestamp when created
  createdAt: string;
}

/**
 * Action Context
 * Provides capabilities to action handlers (similar to ListenerContext)
 */
export interface ActionContext {
  // Session information
  sessionId: string;

  // Email API operations
  emailAPI: {
    getInbox(options?: { limit?: number; includeRead?: boolean }): Promise<Email[]>;
    searchEmails(criteria: EmailSearchCriteria): Promise<Email[]>;
    searchWithGmailQuery(query: string): Promise<Email[]>;
    getEmailsByIds(ids: string[]): Promise<Email[]>;
    getEmailById(id: string): Promise<Email | null>;
  };

  // Direct email operations (similar to listeners)
  archiveEmail(emailId: string): Promise<void>;
  starEmail(emailId: string): Promise<void>;
  unstarEmail(emailId: string): Promise<void>;
  markAsRead(emailId: string): Promise<void>;
  markAsUnread(emailId: string): Promise<void>;
  addLabel(emailId: string, label: string): Promise<void>;
  removeLabel(emailId: string, label: string): Promise<void>;

  // Send emails
  sendEmail(options: {
    to: string;
    subject: string;
    body: string;
    cc?: string;
    bcc?: string;
    replyTo?: string;
  }): Promise<{ messageId: string }>;

  // AI/Agent capabilities
  callAgent<T = any>(options: {
    prompt: string;
    systemPrompt?: string;
    tools?: string[];
    maxTokens?: number;
  }): Promise<T>;

  // Session messaging (inject messages into chat)
  addUserMessage(content: string): void;
  addAssistantMessage(content: string): void;
  addSystemMessage(content: string): void;

  // Notifications
  notify(message: string, options?: {
    priority?: "low" | "normal" | "high";
    type?: "info" | "success" | "warning" | "error";
  }): void;

  // External API access
  fetch(url: string, options?: RequestInit): Promise<Response>;

  // Logging
  log(message: string, level?: "info" | "warn" | "error"): void;
}

/**
 * Action Result
 * Returned by handler to indicate execution outcome
 */
export interface ActionResult {
  // Whether action succeeded
  success: boolean;

  // Human-readable message describing result
  message: string;

  // Optional structured data to return
  data?: Record<string, any>;

  // Optional array of follow-up actions to suggest
  suggestedActions?: ActionInstance[];

  // Whether to refresh inbox after this action
  refreshInbox?: boolean;
}

/**
 * Action Log Entry
 * Stored in .logs/actions/ for audit trail
 */
export interface ActionLogEntry {
  timestamp: string;
  instanceId: string;
  templateId: string;
  sessionId: string;
  params: Record<string, any>;
  result: ActionResult;
  duration: number; // milliseconds
  error?: string;
}
```
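
Since the agent generates `params`, it is worth checking them against `parameterSchema` before a handler runs. The following is a minimal sketch, assuming parameters are limited to the `string`, `number`, and `boolean` types used in this spec; it is not a full JSON Schema validator. `ParameterSchema` and `ValidationResult` are hypothetical names; `validateParams` is the function called under Error Handling.

```typescript
// Hypothetical alias for ActionTemplate["parameterSchema"].
interface ParameterSchema {
  type: "object";
  properties: Record<string, {
    type: string;
    description: string;
    enum?: string[];
    default?: unknown;
  }>;
  required?: string[];
}

interface ValidationResult {
  valid: boolean;
  params: Record<string, unknown>;
  errors: string[];
}

// Sketch of validateParams. Assumption: only primitive types, so `typeof` is enough.
function validateParams(
  input: Record<string, unknown>,
  schema: ParameterSchema
): ValidationResult {
  const params: Record<string, unknown> = {};
  const errors: string[] = [];

  // Iterating over the schema drops any keys it does not declare.
  for (const [key, spec] of Object.entries(schema.properties)) {
    const value = input[key] ?? spec.default;

    if (value === undefined) {
      if (schema.required?.includes(key)) {
        errors.push(`Missing required parameter: ${key}`);
      }
      continue;
    }
    if (typeof value !== spec.type) {
      errors.push(`${key} must be of type ${spec.type}`);
      continue;
    }
    if (spec.enum && !spec.enum.includes(value as string)) {
      errors.push(`${key} must be one of: ${spec.enum.join(", ")}`);
      continue;
    }
    params[key] = value;
  }

  return { valid: errors.length === 0, params, errors };
}
```

Running such a check when an instance is registered, rather than when it is clicked, would keep malformed actions from ever being rendered as buttons.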

## Action Lifecycle

### 1. Agent Creates Action Instance

During a chat conversation, the agent identifies the need for a specific action:

```typescript
// Agent's internal process (conceptual)
// User: "I need to follow up on the ACME Corp invoice payment"
// Agent searches emails, finds Invoice #2024-001 is 15 days overdue

// Agent creates action instances via special format in chat response
{
  type: "actions",
  actions: [
    {
      instanceId: "act_abc123",
      templateId: "send_payment_reminder_acme",
      label: "Send payment reminder to ACME Corp for Invoice #2024-001",
      description: "Invoice #2024-001 ($5,000) is 15 days past due",
      params: {
        invoiceNumber: "INV-2024-001",
        amount: "$5,000",
        dueDate: "December 15, 2024",
        daysPastDue: 15
      },
      style: "primary",
      sessionId: "session_xyz",
      createdAt: "2025-01-06T10:30:00Z"
    }
  ]
}
```
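
Derived values such as `daysPastDue` are easy for a model to get wrong, so one option is to compute them in code. This sketch assumes the due date is available as an ISO `YYYY-MM-DD` string and is interpreted in UTC; `computeDaysPastDue` is a hypothetical helper.

```typescript
const MS_PER_DAY = 24 * 60 * 60 * 1000;

// Hypothetical helper. Assumption: dueDateIso is "YYYY-MM-DD", treated as UTC midnight.
function computeDaysPastDue(dueDateIso: string, now: Date): number {
  const due = Date.parse(`${dueDateIso}T00:00:00Z`);
  if (Number.isNaN(due)) {
    throw new Error(`Invalid due date: ${dueDateIso}`);
  }
  // Count whole elapsed days; invoices that are not yet due report 0.
  return Math.max(0, Math.floor((now.getTime() - due) / MS_PER_DAY));
}

console.log(computeDaysPastDue("2024-12-15", new Date("2024-12-30T10:30:00Z"))); // 15
```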

### 2. Frontend Renders Action Buttons

The client receives action instances over the WebSocket and renders them as interactive buttons:

```typescript
// Message type from server → client
{
  type: "action_instances",
  actions: ActionInstance[],
  sessionId: string
}
```

### 3. User Clicks Action

The frontend sends an execution request:

```typescript
// Example message from client → server
const executeRequest = {
  type: "execute_action",
  instanceId: "act_abc123",
  sessionId: "session_xyz"
};
```

### 4. Backend Executes Action

```typescript
// ActionsManager workflow:
// 1. Look up action instance
// 2. Load template by templateId
// 3. Create ActionContext with full capabilities
// 4. Call template's handler(params, context)
// 5. Log execution to .logs/actions/
// 6. Return result to client
// 7. Inject result message into chat session
```
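
The steps above can be sketched as a handler for `execute_action` messages. This is one possible wiring, assuming `executeAction` covers template lookup, the handler call, and logging (steps 2, 4, and 5). `ExecuteDeps`, `createContext`, `send`, and `handleExecuteAction` are hypothetical names, the interfaces are trimmed to the fields used here, and the session ownership check and the use of `addAssistantMessage` for step 7 are assumptions.

```typescript
// Trimmed versions of the shared types.
interface ActionResult { success: boolean; message: string; }
interface ActionInstance { instanceId: string; templateId: string; sessionId: string; }
interface ActionContext {
  sessionId: string;
  addAssistantMessage(content: string): void;
}

// Hypothetical dependency bundle; createContext and send are assumptions.
interface ExecuteDeps {
  getInstance(instanceId: string): ActionInstance | undefined;
  executeAction(instanceId: string, context: ActionContext): Promise<ActionResult>;
  createContext(sessionId: string): ActionContext;
  send(message: {
    type: "action_result";
    instanceId: string;
    result: ActionResult;
    sessionId: string;
  }): void;
}

async function handleExecuteAction(
  request: { instanceId: string; sessionId: string },
  deps: ExecuteDeps
): Promise<ActionResult> {
  const { instanceId, sessionId } = request;

  // Step 1: look up the instance. Assumption: reject instances from other sessions.
  const instance = deps.getInstance(instanceId);
  if (!instance || instance.sessionId !== sessionId) {
    const notFound: ActionResult = { success: false, message: "Action instance not found" };
    deps.send({ type: "action_result", instanceId, result: notFound, sessionId });
    return notFound;
  }

  // Step 3: build the context, then delegate steps 2, 4, and 5.
  const context = deps.createContext(sessionId);
  const result = await deps.executeAction(instanceId, context);

  // Steps 6 and 7: return the result to the client and add it to the chat.
  deps.send({ type: "action_result", instanceId, result, sessionId });
  context.addAssistantMessage(result.message);
  return result;
}
```

The ownership check only helps if the server also confirms that `sessionId` belongs to the connection that sent the request.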

### 5. Result Displayed

The result appears as a new chat message, and the UI updates accordingly (for example, refreshing the inbox when `refreshInbox` is set).

## Complete Template Examples

### 1. Send Payment Reminder to ACME Corp

```typescript
// agent/custom_scripts/actions/send-payment-reminder-to-acme.ts
import type { ActionTemplate, ActionContext, ActionResult } from "../types";

export const config: ActionTemplate = {
  id: "send_payment_reminder_acme",
  name: "Send Payment Reminder to ACME Corp",
  description: "Send a payment reminder email to ACME Corp for overdue invoices",
  icon: "💰",
  parameterSchema: {
    type: "object",
    properties: {
      invoiceNumber: {
        type: "string",
        description: "Invoice number (e.g., INV-2024-001)"
      },
      amount: {
        type: "string",
        description: "Invoice amount (e.g., '$5,000')"
      },
      dueDate: {
        type: "string",
        description: "Original due date"
      },
      daysPastDue: {
        type: "number",
        description: "Number of days past due"
      }
    },
    required: ["invoiceNumber", "amount", "dueDate", "daysPastDue"]
  }
};

export async function handler(
  params: Record<string, any>,
  context: ActionContext
): Promise<ActionResult> {
  const { invoiceNumber, amount, dueDate, daysPastDue } = params;
  const acmeEmail = "accounts.payable@acmecorp.com";

  context.log(`Sending payment reminder for ${invoiceNumber} to ACME Corp`);

  const body = `Hi ACME Accounts Payable Team,

This is a friendly reminder that Invoice ${invoiceNumber} for ${amount} was due on ${dueDate} and is now ${daysPastDue} days past due.

Please process payment at your earliest convenience. If you have already sent payment, please disregard this notice.

Invoice Details:
- Invoice #: ${invoiceNumber}
- Amount: ${amount}
- Due Date: ${dueDate}
- Days Past Due: ${daysPastDue}

If you have any questions or need a copy of the invoice, please let me know.

Best regards`;

  try {
    const result = await context.sendEmail({
      to: acmeEmail,
      subject: `Payment Reminder: Invoice ${invoiceNumber} - ${daysPastDue} Days Past Due`,
      body
    });

    context.notify(`Payment reminder sent to ACME Corp for ${invoiceNumber}`, {
      type: "success",
      priority: "normal"
    });

    return {
      success: true,
      message: `Payment reminder sent to ACME Corp for ${invoiceNumber}`,
      data: { messageId: result.messageId, invoiceNumber }
    };
  } catch (error) {
    context.log(`Failed to send payment reminder: ${error}`, "error");

    return {
      success: false,
      message: `Failed to send payment reminder: ${error.message}`
    };
  }
}
```

### 2. Archive Old Newsletters

```typescript
// agent/custom_scripts/actions/archive-old-newsletters.ts
import type { ActionTemplate, ActionContext, ActionResult } from "../types";

export const config: ActionTemplate = {
  id: "archive_old_newsletters",
  name: "Archive Old Newsletters",
  description: "Archive newsletter emails older than 30 days from TechCrunch, Morning Brew, and Hacker News",
  icon: "📰",
  parameterSchema: {
    type: "object",
    properties: {
      daysOld: {
        type: "number",
        description: "Archive newsletters older than this many days",
        default: 30
      }
    },
    required: []
  }
};

export async function handler(
  params: Record<string, any>,
  context: ActionContext
): Promise<ActionResult> {
  const { daysOld = 30 } = params;

  // Calculate date threshold
  const cutoffDate = new Date();
  cutoffDate.setDate(cutoffDate.getDate() - daysOld);
  const dateStr = cutoffDate.toISOString().split('T')[0].replace(/-/g, '/');

  // Gmail query for newsletters from specific senders older than threshold
  const query = `(from:newsletter@techcrunch.com OR from:crew@morningbrew.com OR from:noreply@hackernewsletter.com) before:${dateStr}`;

  context.log(`Archiving newsletters older than ${daysOld} days`);

  try {
    const emails = await context.emailAPI.searchWithGmailQuery(query);

    context.log(`Found ${emails.length} old newsletters to archive`);

    let archived = 0;
    for (const email of emails) {
      await context.archiveEmail(email.message_id);
      archived++;
    }

    context.notify(`Archived ${archived} old newsletters`, {
      type: "success",
      priority: "normal"
    });

    return {
      success: true,
      message: `Archived ${archived} newsletters older than ${daysOld} days`,
      data: {
        archivedCount: archived,
        daysOld,
        sources: ["TechCrunch", "Morning Brew", "Hacker News"]
      },
      refreshInbox: true
    };
  } catch (error) {
    context.log(`Failed to archive newsletters: ${error}`, "error");
    return {
      success: false,
      message: `Failed to archive newsletters: ${error.message}`
    };
  }
}
```
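
The archive loop stops at the first failing email, and the error result does not say how many emails were already archived. A minimal sketch of a per-item alternative, assuming each operation is independent of the others; `BatchOutcome` and `processEach` are hypothetical names.

```typescript
interface BatchOutcome {
  succeeded: string[];
  failed: { id: string; reason: string }[];
}

// Hypothetical helper. Assumption: one failed item should not block the rest.
async function processEach(
  ids: string[],
  operation: (id: string) => Promise<void>
): Promise<BatchOutcome> {
  const outcome: BatchOutcome = { succeeded: [], failed: [] };

  // Items run one at a time, in order.
  for (const id of ids) {
    try {
      await operation(id);
      outcome.succeeded.push(id);
    } catch (error) {
      const reason = error instanceof Error ? error.message : String(error);
      outcome.failed.push({ id, reason });
    }
  }
  return outcome;
}
```

A handler could call `processEach(emails.map(e => e.message_id), id => context.archiveEmail(id))` and report both counts in `data`.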

### 3. Summarize CEO Weekly Updates

```typescript
// agent/custom_scripts/actions/summarize-weekly-updates-from-ceo.ts
import type { ActionTemplate, ActionContext, ActionResult } from "../types";

export const config: ActionTemplate = {
  id: "summarize_ceo_weekly_updates",
  name: "Summarize CEO Weekly Updates",
  description: "Generate a concise summary of the CEO's weekly update emails focusing on key initiatives and decisions",
  icon: "📊",
  parameterSchema: {
    type: "object",
    properties: {
      weeksBack: {
        type: "number",
        description: "Number of weeks to look back (default: 4)",
        default: 4
      }
    },
    required: []
  }
};

export async function handler(
  params: Record<string, any>,
  context: ActionContext
): Promise<ActionResult> {
  const { weeksBack = 4 } = params;

  context.log(`Finding CEO weekly updates from the last ${weeksBack} weeks`);

  try {
    // Search for CEO updates (assuming CEO email is sarah.chen@company.com)
    const query = `from:sarah.chen@company.com subject:"Weekly Update" newer_than:${weeksBack * 7}d`;
    const emails = await context.emailAPI.searchWithGmailQuery(query);

    if (emails.length === 0) {
      return {
        success: false,
        message: `No CEO weekly updates found in the last ${weeksBack} weeks`
      };
    }

    context.log(`Found ${emails.length} CEO weekly updates`);

    // Sort by date, most recent first
    emails.sort((a, b) => new Date(b.received_at).getTime() - new Date(a.received_at).getTime());

    const emailContent = emails.map((e, idx) => {
      const date = new Date(e.received_at).toLocaleDateString();
      return `## Week ${emails.length - idx} (${date})\nSubject: ${e.subject}\n\n${e.body_text}`;
    }).join("\n\n---\n\n");

    const prompt = `You are reviewing the CEO's weekly update emails over the past ${weeksBack} weeks.

Please provide a comprehensive summary with the following sections:
1. **Key Strategic Initiatives**: Major projects and strategic priorities mentioned
2. **Important Decisions**: Key decisions made by leadership
3. **Company Performance**: Highlights about metrics, growth, or achievements
4. **Team Updates**: Significant hiring, org changes, or team accomplishments
5. **Action Items for Leadership**: Any calls to action or requests for the leadership team

Here are the emails:

${emailContent}`;

    const summary = await context.callAgent<string>({
      prompt,
      maxTokens: 2000
    });

    // Inject summary into chat
    context.addAssistantMessage(`📊 **CEO Weekly Updates Summary (Last ${weeksBack} weeks)**\n\n${summary}`);

    return {
      success: true,
      message: `Summarized ${emails.length} CEO weekly updates from the last ${weeksBack} weeks`,
      data: {
        summary,
        emailCount: emails.length,
        weeksBack
      }
    };
  } catch (error) {
    context.log(`Failed to summarize CEO updates: ${error}`, "error");
    return {
      success: false,
      message: `Failed to generate summary: ${error.message}`
    };
  }
}
```

### 4. Label Urgent Customer Support Emails

```typescript
// agent/custom_scripts/actions/label-urgent-customer-support.ts
import type { ActionTemplate, ActionContext, ActionResult } from "../types";

export const config: ActionTemplate = {
  id: "label_urgent_customer_support",
  name: "Label Urgent Customer Support Emails",
  description: "Identify and label customer support emails that contain urgent keywords or are from VIP customers",
  icon: "🚨",
  parameterSchema: {
    type: "object",
    properties: {
      hoursBack: {
        type: "number",
        description: "How many hours back to check (default: 24)",
        default: 24
      }
    },
    required: []
  }
};

export async function handler(
  params: Record<string, any>,
  context: ActionContext
): Promise<ActionResult> {
  const { hoursBack = 24 } = params;

  context.log(`Checking for urgent customer support emails from the last ${hoursBack} hours`);

  try {
    // Search for support emails from the last N hours
    const query = `to:support@company.com newer_than:${Math.ceil(hoursBack / 24)}d`;
    const emails = await context.emailAPI.searchWithGmailQuery(query);

    context.log(`Found ${emails.length} support emails`);

    // VIP customer domains
    const vipDomains = ["@bigclient.com", "@enterprise.com", "@fortune500.com"];

    // Urgent keywords
    const urgentKeywords = [
      "urgent", "asap", "critical", "emergency", "down",
      "not working", "broken", "immediately", "production issue",
      "security breach", "data loss"
    ];

    const urgentEmails = emails.filter(email => {
      // Check if from VIP domain
      const isVIP = vipDomains.some(domain => email.from_address.includes(domain));

      // Check for urgent keywords in subject or body
      const text = `${email.subject} ${email.body_text}`.toLowerCase();
      const hasUrgentKeyword = urgentKeywords.some(keyword => text.includes(keyword));

      return isVIP || hasUrgentKeyword;
    });

    context.log(`Identified ${urgentEmails.length} urgent support emails`);

    // Label urgent emails
    for (const email of urgentEmails) {
      await context.addLabel(email.message_id, "URGENT");
      await context.starEmail(email.message_id);
    }

    // Create a summary message
    const vipCount = urgentEmails.filter(e =>
      vipDomains.some(domain => e.from_address.includes(domain))
    ).length;

    const summaryMsg = urgentEmails.length > 0
      ? `🚨 Labeled ${urgentEmails.length} urgent support emails (${vipCount} from VIP customers)`
      : "No urgent support emails found";

    context.notify(summaryMsg, {
      type: urgentEmails.length > 0 ? "warning" : "info",
      priority: urgentEmails.length > 0 ? "high" : "normal"
    });

    return {
      success: true,
      message: summaryMsg,
      data: {
        totalChecked: emails.length,
        urgentFound: urgentEmails.length,
        vipCount
      },
      refreshInbox: true
    };
  } catch (error) {
    context.log(`Failed to label urgent support emails: ${error}`, "error");
    return {
      success: false,
      message: `Failed to label urgent emails: ${error.message}`
    };
  }
}
```

### 5. Forward Bug Reports to Engineering

```typescript
// agent/custom_scripts/actions/forward-bugs-to-engineering.ts
import type { ActionTemplate, ActionContext, ActionResult } from "../types";

export const config: ActionTemplate = {
  id: "forward_bugs_to_engineering",
  name: "Forward Bug Reports to Engineering",
  description: "Forward customer bug reports to the engineering team with priority assessment and reproduction steps",
  icon: "🐛",
  parameterSchema: {
    type: "object",
    properties: {
      emailId: {
        type: "string",
        description: "Bug report email to forward"
      },
      priority: {
        type: "string",
        description: "Bug priority level",
        enum: ["P0 - Critical", "P1 - High", "P2 - Medium", "P3 - Low"]
      },
      affectedFeature: {
        type: "string",
        description: "Which feature/component is affected"
      },
      reproducible: {
        type: "boolean",
        description: "Whether the bug is reproducible"
      }
    },
    required: ["emailId", "priority", "affectedFeature"]
  }
};

export async function handler(
  params: Record<string, any>,
  context: ActionContext
): Promise<ActionResult> {
  const { emailId, priority, affectedFeature, reproducible = false } = params;

  const engineeringTeam = "engineering@company.com";
  const engineeringSlack = "#eng-bugs";

  context.log(`Forwarding bug report to engineering team`);

  try {
    const email = await context.emailAPI.getEmailById(emailId);

    if (!email) {
      return {
        success: false,
        message: "Bug report email not found"
      };
    }

    // Extract key info using AI
    const analysisPrompt = `Analyze this bug report and extract:
1. Steps to reproduce (if mentioned)
2. Expected behavior
3. Actual behavior
4. User environment (browser, OS, version, etc.)
5. Error messages or screenshots mentioned

Bug Report:
From: ${email.from_address}
Subject: ${email.subject}

${email.body_text}

Provide the analysis in a structured format.`;

    const analysis = await context.callAgent<string>({
      prompt: analysisPrompt,
      maxTokens: 1000
    });

    const forwardBody = `🐛 **Bug Report Forwarded from Customer Support**

**Priority:** ${priority}
**Affected Feature:** ${affectedFeature}
**Reproducible:** ${reproducible ? "Yes" : "Unknown"}
**Reporter:** ${email.from_address}
**Reported:** ${new Date(email.received_at).toLocaleString()}

---

**AI Analysis:**

${analysis}

---

**Original Email:**

Subject: ${email.subject}

${email.body_text}

---

Please investigate and update the ticket in Linear. Tag in ${engineeringSlack} when you have an update.`;

    await context.sendEmail({
      to: engineeringTeam,
      subject: `[${priority}] Bug Report: ${affectedFeature} - ${email.subject}`,
      body: forwardBody
    });

    // Add label to original email
    await context.addLabel(emailId, "FORWARDED_TO_ENG");

    context.notify(`Bug report forwarded to engineering team`, {
      type: "success",
      priority: priority.startsWith("P0") || priority.startsWith("P1") ? "high" : "normal"
    });

    return {
      success: true,
      message: `Bug report forwarded to engineering team with ${priority} priority`,
      data: {
        priority,
        affectedFeature,
        originalSender: email.from_address
      }
    };
  } catch (error) {
    context.log(`Failed to forward bug report: ${error}`, "error");
    return {
      success: false,
      message: `Failed to forward bug report: ${error.message}`
    };
  }
}
```

## ActionsManager Implementation

```typescript
// ccsdk/actions-manager.ts
import { readdir, watch, appendFile, mkdir } from "fs/promises";
import { join } from "path";
import { existsSync } from "fs";
import type {
  ActionTemplate,
  ActionInstance,
  ActionContext,
  ActionResult,
  ActionLogEntry
} from "../agent/custom_scripts/types";

export class ActionsManager {
  private actionsDir = join(process.cwd(), "agent/custom_scripts/actions");
  private logsDir = join(process.cwd(), "agent/custom_scripts/.logs/actions");
  private templates: Map<string, {
    config: ActionTemplate;
    handler: Function;
  }> = new Map();
  private instances: Map<string, ActionInstance> = new Map();

  constructor() {
    this.ensureLogsDir();
  }

  /**
   * Ensure logs directory exists
   */
  private async ensureLogsDir() {
    if (!existsSync(this.logsDir)) {
      await mkdir(this.logsDir, { recursive: true });
    }
  }

  /**
   * Load all action templates from directory
   */
  async loadAllTemplates(): Promise<ActionTemplate[]> {
    this.templates.clear();

    try {
      const files = await readdir(this.actionsDir);

      for (const file of files) {
        if (file.endsWith(".ts") && !file.startsWith("_")) {
          await this.loadTemplate(file);
        }
      }
    } catch (error) {
      console.error("Error loading action templates:", error);
    }

    return Array.from(this.templates.values()).map(t => t.config);
  }

  /**
   * Load a single template file
   */
  private async loadTemplate(filename: string) {
    try {
      const filePath = join(this.actionsDir, filename);
      // The timestamp query is meant to bypass the module cache so edited templates reload
      const module = await import(`${filePath}?t=${Date.now()}`);

      if (module.config?.id && typeof module.handler === "function") {
        this.templates.set(module.config.id, {
          config: module.config,
          handler: module.handler
        });
        console.log(`Loaded action template: ${module.config.id}`);
      } else {
        console.warn(`Invalid action template ${filename}: missing config or handler`);
      }
    } catch (error) {
      console.error(`Error loading template ${filename}:`, error);
    }
  }

  /**
   * Get template by ID
   */
  getTemplate(id: string): ActionTemplate | undefined {
    return this.templates.get(id)?.config;
  }

  /**
   * Get all templates
   */
  getAllTemplates(): ActionTemplate[] {
    return Array.from(this.templates.values()).map(t => t.config);
  }

  /**
   * Register an action instance created by agent
   */
  registerInstance(instance: ActionInstance): void {
    this.instances.set(instance.instanceId, instance);
  }

  /**
   * Get action instance by ID
   */
  getInstance(instanceId: string): ActionInstance | undefined {
    return this.instances.get(instanceId);
  }

  /**
   * Execute an action instance
   */
  async executeAction(
    instanceId: string,
    context: ActionContext
  ): Promise<ActionResult> {
    const startTime = Date.now();
    const instance = this.instances.get(instanceId);

    if (!instance) {
      return {
        success: false,
        message: "Action instance not found"
      };
    }

    const template = this.templates.get(instance.templateId);

    if (!template) {
      return {
        success: false,
        message: `Template "${instance.templateId}" not found`
      };
    }

    let result: ActionResult;
    let error: string | undefined;

    try {
      // Execute handler
      context.log(`Executing action: ${instance.label}`);
      result = await template.handler(instance.params, context);
    } catch (err) {
      error = err.message;
      result = {
        success: false,
        message: `Action failed: ${error}`
      };
      context.log(`Action failed: ${error}`, "error");
    }

    const duration = Date.now() - startTime;

    // Log execution
    await this.logExecution({
      timestamp: new Date().toISOString(),
      instanceId: instance.instanceId,
      templateId: instance.templateId,
      sessionId: instance.sessionId,
      params: instance.params,
      result,
      duration,
      error
    });

    return result;
  }

  /**
   * Log action execution to JSONL file
   */
  private async logExecution(entry: ActionLogEntry) {
    try {
      const date = new Date().toISOString().split("T")[0];
      const logFile = join(this.logsDir, `${date}.jsonl`);
      await appendFile(logFile, JSON.stringify(entry) + "\n");
    } catch (error) {
      console.error("Failed to log action execution:", error);
    }
  }

  /**
   * Watch for template file changes
   */
  async watchTemplates(onChange: (templates: ActionTemplate[]) => void) {
    try {
      const watcher = watch(this.actionsDir);

      for await (const event of watcher) {
        if (event.filename?.endsWith(".ts")) {
          console.log(`Action template ${event.eventType}: ${event.filename}`);
          const templates = await this.loadAllTemplates();
          onChange(templates);
        }
      }
    } catch (error) {
      console.error("Error watching action templates:", error);
    }
  }

  /**
   * Get execution logs for a template
   */
  async getTemplateLogs(templateId: string, limit: number = 50): Promise<ActionLogEntry[]> {
    // Implementation would read JSONL files and filter by templateId
    // Similar to ListenersManager.getListenerLogs()
    return [];
  }

  /**
   * Clean up old action instances (optional)
   */
  pruneInstances(maxAge: number = 3600000) { // 1 hour default
    const now = Date.now();
    for (const [id, instance] of this.instances) {
      const age = now - new Date(instance.createdAt).getTime();
      if (age > maxAge) {
        this.instances.delete(id);
      }
    }
  }
}
```
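
`getTemplateLogs` is left as a stub. One way to fill in its filtering step, assuming the `YYYY-MM-DD.jsonl` file names written by `logExecution` and newest-first ordering of results, is sketched here. `LogEntry` and `selectTemplateLogs` are hypothetical names, and file contents are passed in so the logic stays independent of the file system.

```typescript
// Trimmed version of ActionLogEntry.
interface LogEntry {
  timestamp: string;
  instanceId: string;
  templateId: string;
}

// Hypothetical helper. `files` maps a file name such as "2024-12-30.jsonl" to its contents.
function selectTemplateLogs(
  files: Record<string, string>,
  templateId: string,
  limit: number = 50
): LogEntry[] {
  const matches: LogEntry[] = [];

  // ISO dates sort lexicographically, so reversing puts the newest file first.
  const newestFirst = Object.keys(files)
    .filter(fileName => fileName.endsWith(".jsonl"))
    .sort()
    .reverse();

  for (const fileName of newestFirst) {
    // Entries are appended, so the last line is the most recent.
    for (const line of files[fileName].split("\n").reverse()) {
      if (matches.length >= limit) return matches;
      if (!line.trim()) continue;
      try {
        const entry = JSON.parse(line) as LogEntry;
        if (entry.templateId === templateId) matches.push(entry);
      } catch {
        // Skip malformed lines, such as a partially written entry.
      }
    }
  }
  return matches;
}
```

The method could build `files` with `readdir` and `readFile` from `fs/promises` on `this.logsDir`, then return this function's output.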

## WebSocket Protocol

### Server → Client Messages

```typescript
// Send available templates (on connection)
{
  type: "action_templates",
  templates: ActionTemplate[]
}

// Send action instances (generated by agent during conversation)
{
  type: "action_instances",
  actions: ActionInstance[],
  sessionId: string
}

// Action execution result
{
  type: "action_result",
  instanceId: string,
  result: ActionResult,
  sessionId: string
}
```
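
Because every message carries a literal `type`, the client can treat them as a discriminated union. A minimal sketch, assuming the client tracks one active session and ignores messages for other sessions; `ServerMessage`, `ClientState`, and `applyServerMessage` are hypothetical names, and the shared types are trimmed.

```typescript
// Trimmed versions of the shared types.
interface ActionTemplate { id: string; name: string; }
interface ActionInstance { instanceId: string; label: string; }
interface ActionResult { success: boolean; message: string; }

type ServerMessage =
  | { type: "action_templates"; templates: ActionTemplate[] }
  | { type: "action_instances"; actions: ActionInstance[]; sessionId: string }
  | { type: "action_result"; instanceId: string; result: ActionResult; sessionId: string };

// Hypothetical client-side state.
interface ClientState {
  templates: ActionTemplate[];
  actions: ActionInstance[];
  results: Record<string, ActionResult>;
}

function applyServerMessage(
  state: ClientState,
  message: ServerMessage,
  activeSessionId: string
): ClientState {
  switch (message.type) {
    case "action_templates":
      // Templates are not session-scoped; replace the whole list.
      return { ...state, templates: message.templates };
    case "action_instances":
      // Assumption: messages for other sessions are ignored.
      if (message.sessionId !== activeSessionId) return state;
      return { ...state, actions: [...state.actions, ...message.actions] };
    case "action_result":
      if (message.sessionId !== activeSessionId) return state;
      return { ...state, results: { ...state.results, [message.instanceId]: message.result } };
    default: {
      // Fails to compile if a variant is added to ServerMessage but not handled here.
      const unhandled: never = message;
      throw new Error(`Unhandled message: ${JSON.stringify(unhandled)}`);
    }
  }
}
```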

### Client → Server Messages

```typescript
// Execute action
{
  type: "execute_action",
  instanceId: string,
  sessionId: string
}
```
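
TypeScript types are not enforced on data arriving over a socket, so the server may want to check the shape at runtime. A minimal sketch, assuming messages arrive as JSON text; `ExecuteActionMessage` and `parseExecuteAction` are hypothetical names.

```typescript
interface ExecuteActionMessage {
  type: "execute_action";
  instanceId: string;
  sessionId: string;
}

// Hypothetical helper. Returns null for anything that is not a valid execute request.
function parseExecuteAction(raw: string): ExecuteActionMessage | null {
  let data: unknown;
  try {
    data = JSON.parse(raw);
  } catch {
    return null;
  }
  if (typeof data !== "object" || data === null) return null;

  const { type, instanceId, sessionId } = data as Record<string, unknown>;
  if (type !== "execute_action") return null;
  if (typeof instanceId !== "string" || typeof sessionId !== "string") return null;

  // Rebuild the object so extra client-supplied fields are discarded.
  return { type: "execute_action", instanceId, sessionId };
}
```

The request carries no `params`, so the client can only trigger an instance the server already registered; it cannot change what that instance does.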

## Frontend Integration

### ActionButton Component

```typescript
// client/components/ActionButton.tsx
import { ActionInstance } from "../types";

interface ActionButtonProps {
  action: ActionInstance;
  onExecute: (instanceId: string) => void;
  loading?: boolean;
}

export function ActionButton({ action, onExecute, loading }: ActionButtonProps) {
  const styleClass = {
    primary: "bg-blue-600 hover:bg-blue-700 text-white",
    secondary: "bg-gray-200 hover:bg-gray-300 text-gray-800",
    danger: "bg-red-600 hover:bg-red-700 text-white"
  }[action.style || "primary"];

  return (
    <button
      onClick={() => onExecute(action.instanceId)}
      disabled={loading}
      className={`
        px-3 py-1.5 rounded-md text-sm font-medium
        transition-colors duration-200
        disabled:opacity-50 disabled:cursor-not-allowed
        ${styleClass}
      `}
      title={action.description}
    >
      {loading ? "..." : action.label}
    </button>
  );
}
```

### Actions in Chat Messages

```typescript
// client/components/MessageRenderer.tsx
import { ActionButton } from "./ActionButton";

export function MessageRenderer({ message }: { message: Message }) {
  const { sendMessage } = useWebSocket();

  const handleActionExecute = (instanceId: string) => {
    sendMessage({
      type: "execute_action",
      instanceId,
      sessionId: message.sessionId
    });
  };

  return (
    <div className="message">
      {/* Message content */}
      <div>{message.content}</div>

      {/* Action buttons if present */}
      {message.actions && message.actions.length > 0 && (
        <div className="flex gap-2 mt-3 flex-wrap">
          {message.actions.map(action => (
            <ActionButton
              key={action.instanceId}
              action={action}
              onExecute={handleActionExecute}
            />
          ))}
        </div>
      )}
    </div>
  );
}
```
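
`MessageRenderer` does not pass the `loading` prop, so a button stays clickable while its action runs and an email could be sent twice. One way to drive that prop is to track pending instance IDs. This sketch assumes a click marks an instance as pending and the matching `action_result` clears it; `PendingEvent` and `pendingReducer` are hypothetical names.

```typescript
// Hypothetical events: a button click, or an action_result message arriving.
type PendingEvent =
  | { kind: "clicked"; instanceId: string }
  | { kind: "result"; instanceId: string };

function pendingReducer(
  pending: ReadonlySet<string>,
  change: PendingEvent
): ReadonlySet<string> {
  // Copy instead of mutating so the previous state is left untouched.
  const next = new Set(pending);
  if (change.kind === "clicked") {
    next.add(change.instanceId);
  } else {
    next.delete(change.instanceId);
  }
  return next;
}
```

Used with React's `useReducer`, the component could then render `loading={pending.has(action.instanceId)}` on each `ActionButton`.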

## Agent Integration

### How the Agent Creates Actions

The agent creates action instances during a conversation by including them in its responses:

```typescript
// The agent's response includes action metadata
// This is handled by the backend Session class

// Assumption: both values are supplied by the backend
declare function generateId(): string;
declare const currentSessionId: string;

const response = {
  content: "I found that ACME Corp's invoice is 15 days overdue. Here's what you can do:",
  actions: [
    {
      instanceId: "act_" + generateId(),
      templateId: "send_payment_reminder_acme",
      label: "Send payment reminder to ACME Corp for Invoice #2024-001",
      description: "Invoice #2024-001 ($5,000) is 15 days past due",
      params: {
        invoiceNumber: "INV-2024-001",
        amount: "$5,000",
        dueDate: "December 15, 2024",
        daysPastDue: 15
      },
      style: "primary",
      sessionId: currentSessionId,
      createdAt: new Date().toISOString()
    }
  ]
};
```
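
The agent chooses the template, label, and parameters, while `instanceId`, `sessionId`, and `createdAt` are bookkeeping fields the backend can fill in. A minimal sketch of that step follows; `ActionDraft` and `instantiateActions` are hypothetical names, and dropping drafts with an unknown `templateId` is an assumed policy rather than something the spec requires.

```typescript
type ActionStyle = "primary" | "secondary" | "danger";

// Hypothetical type: the fields the agent supplies.
interface ActionDraft {
  templateId: string;
  label: string;
  description?: string;
  params: Record<string, unknown>;
  style?: ActionStyle;
}

// A draft plus the fields the backend assigns.
interface ActionInstance extends ActionDraft {
  instanceId: string;
  sessionId: string;
  createdAt: string;
}

// Hypothetical helper. generateId and now are injected to keep it testable.
function instantiateActions(
  drafts: ActionDraft[],
  sessionId: string,
  knownTemplateIds: ReadonlySet<string>,
  generateId: () => string,
  now: Date = new Date()
): ActionInstance[] {
  return drafts
    // Assumed policy: skip drafts that name a template that does not exist.
    .filter(draft => knownTemplateIds.has(draft.templateId))
    .map(draft => ({
      ...draft,
      style: draft.style ?? "primary", // same default as ActionButton
      instanceId: "act_" + generateId(),
      sessionId,
      createdAt: now.toISOString()
    }));
}
```

Assigning the backend fields after the spread means they overwrite any same-named values the model might have emitted.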

### System Prompt Addition

Add the following to the agent's system prompt:

```markdown
## Action Capabilities

You can create interactive action buttons that users can click to execute specific operations.

### Available Action Templates:

{INSERT LIST OF TEMPLATES HERE - dynamically loaded}

### How to Create Actions:

When responding to the user, you can include action instances in your response. The system will automatically render them as clickable buttons.

Include actions in a special format:

```json
{
  "actions": [
    {
      "templateId": "send_payment_reminder_acme",
      "label": "Send payment reminder to ACME Corp for Invoice #2024-001",
      "params": {
        "invoiceNumber": "INV-2024-001",
        "amount": "$5,000",
        "dueDate": "December 15, 2024",
        "daysPastDue": 15
      },
      "style": "primary"
    }
  ]
}
```

### Guidelines:

1. **Be Highly Specific**: Actions should be extremely specific to the user's actual workflow, not generic
   - Good: "Send payment reminder to ACME Corp for Invoice #2024-001 (15 days overdue, $5,000)"
   - Bad: "Send email"
   - Templates themselves should be user-specific (e.g., "send_payment_reminder_acme" not "send_email")

2. **Provide Rich Context**: Include description with full details about what this action does

3. **Choose Appropriate Style**:
   - `primary`: Main recommended actions
   - `secondary`: Optional/alternative actions
   - `danger`: Destructive/risky actions (delete, bulk archive, etc.)

4. **Use Correct Template**: Match the template to the specific operation needed

5. **Validate Parameters**: Ensure all required parameters are provided per template schema

6. **Templates are User-Specific**: Each action template should be tailored to the user's specific workflows, vendors, teams, and processes
```
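
This prompt implies two backend steps: filling the template placeholder before the conversation, and pulling the `actions` JSON back out of each reply. A minimal sketch, assuming the agent wraps the JSON in a fenced `json` block as in the prompt's example; `fillTemplateList`, `extractActions`, and the one-line-per-template list format are hypothetical.

```typescript
const PLACEHOLDER = "{INSERT LIST OF TEMPLATES HERE - dynamically loaded}";
const FENCE = "`".repeat(3);

// Hypothetical helper: renders one bullet per template (assumed format).
function fillTemplateList(
  systemPrompt: string,
  templates: { id: string; description: string }[]
): string {
  const list = templates.map(t => `- ${t.id}: ${t.description}`).join("\n");
  // A replacer function stops "$" sequences in descriptions from being
  // interpreted as replacement patterns.
  return systemPrompt.replace(PLACEHOLDER, () => list);
}

// Hypothetical helper: separates chat text from action definitions.
function extractActions(reply: string): { content: string; actions: unknown[] } {
  const pattern = new RegExp(`${FENCE}json\\s*\\n([\\s\\S]*?)\\n${FENCE}`, "g");
  const actions: unknown[] = [];

  const content = reply.replace(pattern, (block: string, body: string) => {
    try {
      const parsed = JSON.parse(body);
      if (!Array.isArray(parsed?.actions)) return block; // unrelated JSON stays visible
      actions.push(...parsed.actions);
      return ""; // hide the raw JSON; buttons are rendered instead
    } catch {
      return block; // malformed JSON is left in the message unchanged
    }
  });

  return { content: content.trim(), actions };
}
```

The extracted items are typed `unknown` because they come from model output and still need to be checked against the template's schema.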

## Logging & Audit Trail

All action executions logged to `.logs/actions/{date}.jsonl`:

```json
{
  "timestamp": "2025-01-06T10:30:45.123Z",
  "instanceId": "act_abc123",
  "templateId": "send_email",
  "sessionId": "session_xyz",
  "params": {
    "to": "vendor@acme.com",
    "subject": "Payment Reminder",
    "body": "..."
  },
  "result": {
    "success": true,
    "message": "Email sent successfully",
    "data": { "messageId": "msg_456" }
  },
  "duration": 1250,
  "error": null
}
```
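
A minimal sketch of writing and reading this log, where `{date}` is the `YYYY-MM-DD` prefix of the current UTC timestamp when the entry is written and `duration` is in milliseconds. The function names and the injected `append` callback are hypothetical.

```typescript
interface ActionLogEntry {
  timestamp: string; // ISO 8601, UTC
  instanceId: string;
  templateId: string;
  sessionId: string;
  params: Record<string, unknown>;
  result: { success: boolean; message: string; data?: unknown };
  duration: number; // milliseconds
  error?: string;
}

// {date} is the first 10 characters of the ISO timestamp.
function logPathFor(timestamp: string): string {
  return `agent/custom_scripts/.logs/actions/${timestamp.slice(0, 10)}.jsonl`;
}

// JSON.stringify escapes newlines inside strings, so each entry stays on one line.
function appendLogEntry(
  entry: ActionLogEntry,
  append: (path: string, data: string) => void
): void {
  append(logPathFor(new Date().toISOString()), JSON.stringify(entry) + "\n");
}

// Parses a day's file back into entries, skipping blank lines.
function parseLog(text: string): ActionLogEntry[] {
  return text
    .split("\n")
    .filter(line => line.trim() !== "")
    .map(line => JSON.parse(line) as ActionLogEntry);
}
```

On Node, `fs.appendFileSync` could serve as `append` once the directory has been created with `fs.mkdirSync("agent/custom_scripts/.logs/actions", { recursive: true })`.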

## Error Handling

### Invalid Template
```typescript
if (!template) {
  return {
    success: false,
    message: `Template "${templateId}" not found. Available templates: ${availableIds.join(", ")}`
  };
}
```

### Missing or Invalid Parameters
```typescript
// Validate against parameterSchema before execution
const validation = validateParams(params, template.config.parameterSchema);
if (!validation.valid) {
  return {
    success: false,
    message: `Invalid parameters: ${validation.errors.join(", ")}`
  };
}
```
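
One possible shape for `validateParams` is sketched here. It assumes `parameterSchema` is a flat, JSON Schema-like object with `properties` and `required`, limited to primitive types; a full JSON Schema validator would be needed for nested or constrained values.

```typescript
// Assumed schema shape: a flat subset of JSON Schema.
interface ParameterSchema {
  properties: Record<string, { type: "string" | "number" | "boolean" }>;
  required?: string[];
}

function validateParams(
  params: Record<string, unknown>,
  schema: ParameterSchema
): { valid: boolean; errors: string[] } {
  const errors: string[] = [];

  // Every required parameter must be present.
  for (const key of schema.required ?? []) {
    if (params[key] === undefined) {
      errors.push(`"${key}" is required`);
    }
  }

  // Every declared parameter that is present must have the declared type.
  for (const [key, spec] of Object.entries(schema.properties)) {
    const value = params[key];
    if (value !== undefined && typeof value !== spec.type) {
      errors.push(`"${key}" must be a ${spec.type}`);
    }
  }

  return { valid: errors.length === 0, errors };
}
```

Collecting all errors rather than stopping at the first one lets the `Invalid parameters` message report every problem at once.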

### Handler Errors
```typescript
try {
  result = await handler(params, context);
} catch (error) {
  return {
    success: false,
    message: `Action failed: ${error.message}`
  };
}
```
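
The three cases above can be chained into one function so that each failure is reported as a `{ success, message }` result. This is a minimal sketch: `runTemplate`, the simplified `Template` type, and the injected validator are assumptions for illustration.

```typescript
type Params = Record<string, unknown>;

interface ActionResult {
  success: boolean;
  message: string;
  data?: unknown;
}

// Simplified, assumed template shape.
interface Template<Ctx> {
  config: { parameterSchema: unknown };
  handler: (params: Params, context: Ctx) => Promise<ActionResult>;
}

type Validator = (params: Params, schema: unknown) => { valid: boolean; errors: string[] };

// Hypothetical helper: template lookup, then validation, then the handler.
async function runTemplate<Ctx>(
  templates: Map<string, Template<Ctx>>,
  templateId: string,
  params: Params,
  context: Ctx,
  validate: Validator
): Promise<ActionResult> {
  const template = templates.get(templateId);
  if (!template) {
    const availableIds = Array.from(templates.keys());
    return {
      success: false,
      message: `Template "${templateId}" not found. Available templates: ${availableIds.join(", ")}`
    };
  }

  const validation = validate(params, template.config.parameterSchema);
  if (!validation.valid) {
    return { success: false, message: `Invalid parameters: ${validation.errors.join(", ")}` };
  }

  try {
    // "return await" is needed so a rejected promise reaches the catch block.
    return await template.handler(params, context);
  } catch (error) {
    const reason = error instanceof Error ? error.message : String(error);
    return { success: false, message: `Action failed: ${reason}` };
  }
}
```

The order matters: the handler runs only after both cheap checks pass, so an invalid request never causes side effects such as a sent email.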

## Best Practices

1. **User-Specific Templates**: Create templates tailored to the user's specific workflows, vendors, customers, and processes (e.g., `send-payment-reminder-to-acme`, not `send-email`)

2. **Descriptive Naming**: Use specific verb-noun-context format (e.g., `forward-bugs-to-engineering`, `archive-old-newsletters`, `summarize-ceo-weekly-updates`)

3. **Very Specific Instances**: Agent should create highly specific action instances with full context in the label and description

4. **Parameter Validation**: Validate all parameters against the template's `parameterSchema` before execution

5. **Error Messages**: Provide clear, actionable error messages

6. **Logging**: Log all executions for audit trail and debugging

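7. **Idempotency**: Design handlers to be idempotent when possible, so that a repeated click or retry does not repeat the side effect

8. **Resource Cleanup**: Prune old action instances periodically so that unused ones do not accumulate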

9. **Testing**: Test handlers thoroughly with edge cases and real user data

10. **Documentation**: Document parameter schemas clearly with examples
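
The idempotency and cleanup practices can be supported by the component that holds action instances. The sketch below deduplicates executions per `instanceId` and prunes by age; it complements idempotent handlers rather than replacing them. `InstanceStore`, its in-memory storage, and allowing retries after a failure are assumptions.

```typescript
interface ActionResult {
  success: boolean;
  message: string;
}

// Hypothetical in-memory store; state is lost when the process restarts.
class InstanceStore {
  private createdAt = new Map<string, number>();
  private results = new Map<string, Promise<ActionResult>>();

  register(instanceId: string, createdAtIso: string): void {
    this.createdAt.set(instanceId, Date.parse(createdAtIso));
  }

  // Repeated calls share one promise while it is running or after it succeeds.
  executeOnce(instanceId: string, run: () => Promise<ActionResult>): Promise<ActionResult> {
    const existing = this.results.get(instanceId);
    if (existing) return existing;

    const pending = run().then(
      result => {
        if (!result.success) this.results.delete(instanceId); // assumed: allow retry
        return result;
      },
      error => {
        this.results.delete(instanceId); // assumed: allow retry
        throw error;
      }
    );
    this.results.set(instanceId, pending);
    return pending;
  }

  // Removes instances older than maxAgeMs and returns how many were removed.
  prune(maxAgeMs: number, now: number = Date.now()): number {
    let removed = 0;
    this.createdAt.forEach((created, instanceId) => {
      if (now - created > maxAgeMs) {
        this.createdAt.delete(instanceId);
        this.results.delete(instanceId);
        removed++;
      }
    });
    return removed;
  }
}
```

Caching the promise, not just the final result, also covers a double click that arrives while the first execution is still in flight.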

