# Changelog

All notable changes to this project will be documented in this file.

The format is based on [Keep a Changelog](https://keepachangelog.com/en/1.0.0/),
and this project adheres to [Semantic Versioning](https://semver.org/spec/v2.0.0.html).

## [Unreleased]

### 🔧 Chores
- Initial project setup and configuration

## [1.0.0] - 2025-08-01

### ✨ Features
- Initial release of the Email IMAP Search Script
- TypeScript implementation built around the EmailSearcher class
- Support for searching email over IMAP using multiple search criteria
- Comprehensive test suite with Jest
- Email search examples and documentation

### 📚 Documentation
- Complete README with setup and usage instructions
- Environment configuration examples
- API documentation for the EmailSearcher class

### 🧪 Tests
- Unit tests for EmailSearcher functionality
- Test coverage reporting
- Continuous integration setup

### 📦 Build System
- TypeScript configuration
- Jest testing framework setup
- npm package configuration

### 👥 Contributors
- Initial development team