- the subagents are in @agent/.claude/agents
- always use bun (not npm, yarn, or pnpm) in this project
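
A minimal sketch of both rules in practice, where each subagent is one `.md` file, commands run from the project root, and tests use Jest. The helper names `list_subagents` and `check_project` are hypothetical.

```shell
# Hypothetical helper: print the file name of each subagent.
list_subagents() {
  dir="${1:-agent/.claude/agents}"
  for file in "$dir"/*.md; do
    [ -e "$file" ] || continue  # skip the literal glob when nothing matches
    basename "$file" .md
  done
}

# Hypothetical helper: install dependencies, then run the Jest tests, using bun only.
check_project() {
  bun install && bunx jest
}
```

The same rule covers other commands: `bun add` instead of `npm install <package>`, `bun run` instead of `npm run`, and `bunx` instead of `npx`.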