# Listeners Specification

## Overview

Listeners are event-driven scripts that watch for specific events (such as an incoming email) and run custom logic when their conditions are met. Each listener is a TypeScript file that exports a configuration object and a handler function.

## Purpose

- Proactively monitor for important emails (e.g., urgent messages from boss)
- Automatically respond to events (e.g., archive newsletters, send notifications)
- Create custom workflows triggered by email patterns
- Provide scheduled/time-based actions (e.g., daily summaries)
- Enable complex conditional logic for email handling

## Architecture

### Directory Structure

```
agent/custom_scripts/
├── listeners/
│   ├── boss-urgent-watcher.ts
│   ├── daily-summary.ts
│   ├── package-tracking.ts
│   └── auto-archive-newsletters.ts
└── types.ts
```

### File Format

Each listener file must export:
1. `config` - Listener configuration
2. `handler` - Async function that executes when triggered

```typescript
// agent/custom_scripts/listeners/example-listener.ts
import type { ListenerConfig, Email, ListenerContext } from "../types";

export const config: ListenerConfig = {
  id: "unique_listener_id",
  name: "Human Readable Name",
  description: "What this listener does",
  enabled: true,
  event: "email_received"
};

export async function handler(email: Email, context: ListenerContext): Promise<void> {
  // Filter and custom logic here
  if (!email.from.includes("example@email.com")) return;

  // Call context methods to make things happen
  await context.notify("Notification message", {
    priority: "high"
  });
}
```
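Listener files are imported at runtime, where TypeScript types are no longer checked, so a loader may want to verify both exports itself. A minimal sketch of such a check; `validateListenerModule` and its error messages are hypothetical and not part of this spec:

```typescript
// Event names from the EventType union
const EVENT_TYPES: string[] = [
  "email_received",
  "email_sent",
  "email_starred",
  "email_archived",
  "email_labeled",
  "scheduled_time"
];

// Hypothetical helper: returns a list of problems (empty when the module looks valid)
function validateListenerModule(mod: unknown): string[] {
  const problems: string[] = [];
  const { config, handler } = (mod ?? {}) as {
    config?: Record<string, unknown> | null;
    handler?: unknown;
  };

  if (typeof handler !== "function") problems.push("handler must be a function");

  // Without a config object there are no fields left to check
  if (typeof config !== "object" || config === null) {
    problems.push("config must be an object");
    return problems;
  }

  if (typeof config.id !== "string" || config.id === "") {
    problems.push("config.id must be a non-empty string");
  }
  if (typeof config.name !== "string") problems.push("config.name must be a string");
  if (typeof config.enabled !== "boolean") problems.push("config.enabled must be a boolean");
  if (typeof config.event !== "string" || !EVENT_TYPES.includes(config.event)) {
    problems.push("config.event must be a known event type");
  }

  return problems;
}
```

Returning every problem at once, rather than a single boolean, gives the listener's author one log line that explains everything to fix.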

## Type Definitions

```typescript
// agent/custom_scripts/types.ts

export interface Email {
  messageId: string;
  from: string;
  to: string;
  subject: string;
  body: string;
  date: string;
  isRead: boolean;
  hasAttachments: boolean;
  labels?: string[];
}

export type EventType =
  | "email_received"        // New email arrives
  | "email_sent"            // User sends an email
  | "email_starred"         // Email is starred
  | "email_archived"        // Email is archived
  | "email_labeled"         // Label added to email
  | "scheduled_time";       // Time-based (cron)

export interface ListenerConfig {
  // Unique identifier for this listener
  id: string;

  // Human-readable name
  name: string;

  // Optional description of what this listener does
  description?: string;

  // Whether this listener is active
  enabled: boolean;

  // Type of event to listen for
  event: EventType;
}

export interface NotifyOptions {
  // Priority for notification display
  priority?: "low" | "normal" | "high";
}

export interface SubagentOptions<T = any> {
  // The prompt to send to the agent
  prompt: string;

  // JSON Schema for structured response
  schema: {
    type: "object";
    properties: Record<string, any>;
    required?: string[];
  };

  // Optional model to use (defaults to haiku for speed)
  model?: "opus" | "sonnet" | "haiku";
}

export interface ListenerContext {
  // Show a notification to the user
  notify(message: string, options?: NotifyOptions): Promise<void>;

  // Email actions
  archiveEmail(emailId: string): Promise<void>;
  starEmail(emailId: string): Promise<void>;
  unstarEmail(emailId: string): Promise<void>;
  markAsRead(emailId: string): Promise<void>;
  markAsUnread(emailId: string): Promise<void>;
  addLabel(emailId: string, label: string): Promise<void>;
  removeLabel(emailId: string, label: string): Promise<void>;

  // Call a subagent with a prompt and get structured response
  callAgent<T = any>(options: SubagentOptions<T>): Promise<T>;
}

export interface ListenerModule {
  config: ListenerConfig;
  handler: (data: any, context: ListenerContext) => Promise<void>;
}
```
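`ListenerModule.handler` types its payload as `any`, so nothing ties `config.event` to the data the handler receives. One possible way to link them is a map from event name to payload type. In this sketch, `EventPayloads`, `TypedListener`, and `defineListener` are hypothetical names, and `Email` and `ListenerContext` are trimmed to the members used:

```typescript
// Trimmed versions of the spec's types
interface Email {
  messageId: string;
  subject: string;
}
interface ListenerContext {
  notify(message: string): Promise<void>;
}

// Hypothetical: maps each event name to the payload its handler receives
interface EventPayloads {
  email_received: Email;
  email_sent: Email;
  email_starred: Email;
  email_archived: Email;
  email_labeled: { email: Email; label: string };
  scheduled_time: { timestamp: Date; cron?: string };
}

interface TypedListener<E extends keyof EventPayloads> {
  config: { id: string; name: string; enabled: boolean; event: E };
  handler: (data: EventPayloads[E], context: ListenerContext) => Promise<void>;
}

// Hypothetical identity function: exists only so E is inferred from config.event
function defineListener<E extends keyof EventPayloads>(
  listener: TypedListener<E>
): TypedListener<E> {
  return listener;
}

const labelLogger = defineListener({
  config: { id: "label_logger", name: "Label Logger", enabled: true, event: "email_labeled" },
  // data is inferred as { email: Email; label: string }
  handler: async (data, context) => {
    await context.notify(`${data.label}: ${data.email.subject}`);
  }
});
```

A listener file could still satisfy the required format with `export const { config, handler } = defineListener({ ... })`.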

## Event Types

### 1. `email_received`

Triggered when a new email arrives.

**Handler receives:** `Email` object and `ListenerContext`

**Example:**
```typescript
export const config: ListenerConfig = {
  id: "urgent_watcher",
  name: "Urgent Email Watcher",
  enabled: true,
  event: "email_received"
};

export async function handler(email: Email, context: ListenerContext): Promise<void> {
  // Filter in handler
  const subject = email.subject.toLowerCase();
  if (!subject.includes("urgent") && !subject.includes("asap")) return;

  await context.notify(`Urgent email: ${email.subject}`, { priority: "high" });
}
```

### 2. `email_sent`

Triggered when the user sends an email.

**Handler receives:** `Email` object (the sent email) and `ListenerContext`

**Example:**
```typescript
export const config: ListenerConfig = {
  id: "track_client_emails",
  name: "Track Client Communications",
  enabled: true,
  event: "email_sent"
};

export async function handler(email: Email, context: ListenerContext): Promise<void> {
  // Track all emails sent to clients
  if (!email.to.includes("client")) return;

  await context.notify(`Sent to client: ${email.subject}`);
  await context.addLabel(email.messageId, "client-sent");
}
```
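A substring test such as `email.to.includes("client")` also matches unrelated addresses like `clientele@other.example`. Comparing recipient domains is stricter. A rough sketch, assuming `to` is a comma-separated header string; the helper names are hypothetical and the regex is a simplification, not a full address parser:

```typescript
// Hypothetical helper: extracts the lowercased domain of each address in a header
// Assumption: simple "Name <user@host>, user@host" headers
function recipientDomains(header: string): string[] {
  const addresses: string[] = header.match(/[^\s<>,;"]+@[^\s<>,;"]+/g) ?? [];
  return addresses.map(address => address.slice(address.lastIndexOf("@") + 1).toLowerCase());
}

// Hypothetical helper: true for the exact domain or any of its subdomains
function sentToDomain(header: string, domain: string): boolean {
  const target = domain.toLowerCase();
  return recipientDomains(header).some(d => d === target || d.endsWith(`.${target}`));
}
```

The handler's filter would then read `if (!sentToDomain(email.to, "client.example")) return;`, where `client.example` is a placeholder domain.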

### 3. `scheduled_time`

Triggered at specified times (cron-based). `ListenerConfig` has no schedule field, so the cron expression belongs in the scheduler's configuration.

**Handler receives:** `{ timestamp: Date, cron?: string }` and `ListenerContext`

**Example:**
```typescript
export const config: ListenerConfig = {
  id: "daily_summary",
  name: "Daily Morning Summary",
  enabled: true,
  event: "scheduled_time"
};

// Schedule this with cron: "0 9 * * *" in scheduler configuration
export async function handler(data: { timestamp: Date }, context: ListenerContext): Promise<void> {
  await context.notify(`Good morning! Daily summary for ${data.timestamp.toDateString()}`);
}
```
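This spec's own `CronScheduler` (see Scheduled Listeners below) uses `node-cron`. A minimal sketch of a hand-written scheduler, assuming `tick` is called once per minute in local time; `cronMatches` and `tick` are hypothetical, and only `*`, single numbers, and comma lists are supported (no ranges, steps, or names), so a real deployment would likely use a cron library:

```typescript
// True if a cron field is "*" or lists the given value
function fieldMatches(field: string, value: number): boolean {
  return field === "*" || field.split(",").some(part => Number(part) === value);
}

// Hypothetical helper: fields are minute, hour, day of month, month, day of week (0 = Sunday)
function cronMatches(cron: string, at: Date): boolean {
  const [minute, hour, dayOfMonth, month, dayOfWeek] = cron.trim().split(/\s+/);
  const domOk = fieldMatches(dayOfMonth, at.getDate());
  const dowOk = fieldMatches(dayOfWeek, at.getDay());

  // Traditional cron: when both day fields are restricted, either one may match
  const bothRestricted = dayOfMonth !== "*" && dayOfWeek !== "*";
  const dayOk = bothRestricted ? domOk || dowOk : domOk && dowOk;

  return (
    fieldMatches(minute, at.getMinutes()) &&
    fieldMatches(hour, at.getHours()) &&
    fieldMatches(month, at.getMonth() + 1) && // getMonth() is zero-based
    dayOk
  );
}

// Hypothetical helper: emits one scheduled_time payload per matching expression
function tick(
  schedules: string[],
  now: Date,
  emit: (data: { timestamp: Date; cron?: string }) => void
): void {
  for (const cron of schedules) {
    if (cronMatches(cron, now)) emit({ timestamp: now, cron });
  }
}
```

Events are dispatched by type, so every `scheduled_time` listener runs on every emitted payload. Passing `cron` along lets a handler skip schedules it does not own, e.g. `if (data.cron !== "0 9 * * *") return;`.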

### 4. `email_starred`

Triggered when an email is starred.

**Handler receives:** `Email` object and `ListenerContext`

**Example:**
```typescript
export const config: ListenerConfig = {
  id: "starred_follow_up",
  name: "Follow Up on Starred Emails",
  enabled: true,
  event: "email_starred"
};

export async function handler(email: Email, context: ListenerContext): Promise<void> {
  const from = email.from.toLowerCase();
  if (!from.includes("boss") && !from.includes("client")) return;

  await context.notify(`Starred important email from ${email.from}`, { priority: "high" });
}
```

### 5. `email_archived`

Triggered when an email is archived.

**Handler receives:** `Email` object and `ListenerContext`

**Example:**
```typescript
export const config: ListenerConfig = {
  id: "track_archived",
  name: "Track Archived Emails",
  enabled: true,
  event: "email_archived"
};

export async function handler(email: Email, context: ListenerContext): Promise<void> {
  // Log important emails that get archived
  if (!email.from.includes("important-sender.com")) return;

  await context.notify(`Archived important email: ${email.subject}`, {
    priority: "low"
  });
}
```

### 6. `email_labeled`

Triggered when a label is added to an email.

**Handler receives:** `{ email: Email, label: string }` and `ListenerContext`

**Example:**
```typescript
export const config: ListenerConfig = {
  id: "workflow_router",
  name: "Workflow Automation Router",
  enabled: true,
  event: "email_labeled"
};

export async function handler(
  data: { email: Email, label: string },
  context: ListenerContext
): Promise<void> {
  // Trigger different workflows based on labels
  if (data.label === "action-required") {
    await context.starEmail(data.email.messageId);
    await context.notify(`Action needed: ${data.email.subject}`, {
      priority: "high"
    });
  }
}
```
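If labels added through `context.addLabel()` are also reported as `email_labeled` events (an assumption; it depends on how the event is emitted), handlers that add or swap labels could keep re-triggering each other. One possible safeguard is to act on each email and label pair only once. `createLabelGuard` is a hypothetical helper:

```typescript
// Hypothetical helper: returns a function that is true only the first time a pair is seen
function createLabelGuard(): (messageId: string, label: string) => boolean {
  const handled = new Set<string>();

  return (messageId, label) => {
    // JSON encoding avoids collisions such as ("a:b", "c") vs ("a", "b:c")
    const key = JSON.stringify([messageId, label]);
    if (handled.has(key)) return false;
    handled.add(key);
    return true;
  };
}

const isFirstTime = createLabelGuard();
```

A handler would start with `if (!isFirstTime(data.email.messageId, data.label)) return;`. The set lives in memory, grows without bound, and resets when the module is reloaded, so a long-running process may prefer to persist it.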

## Complete Examples

### 1. Simple Notification Listener

```typescript
// agent/custom_scripts/listeners/boss-urgent-watcher.ts
import type { ListenerConfig, Email, ListenerContext } from "../types";

export const config: ListenerConfig = {
  id: "boss_urgent_watcher",
  name: "Boss Urgent Email Watcher",
  description: "Notifies immediately when boss sends urgent emails",
  enabled: true,
  event: "email_received"
};

export async function handler(email: Email, context: ListenerContext): Promise<void> {
  // Filter in handler
  if (!email.from.includes("boss@company.com")) return;

  const subject = email.subject.toLowerCase();
  const isUrgent = subject.includes("urgent") ||
                   subject.includes("asap") ||
                   subject.includes("important") ||
                   subject.includes("critical");

  if (!isUrgent) return;

  // Notify
  await context.notify(`🚨 Urgent email from boss: "${email.subject}"`, {
    priority: "high"
  });

  // Also star it for later
  await context.starEmail(email.messageId);
}
```
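Because this handler only acts through its context, it can be exercised without a mailbox by passing a fake context that records calls. A small sketch using a shortened copy of this listener; `createRecordingContext`, `runExample`, and the sample email are hypothetical, and the types are trimmed to what is used:

```typescript
// Trimmed versions of the spec's types
interface Email {
  messageId: string;
  from: string;
  subject: string;
}
interface ListenerContext {
  notify(message: string, options?: { priority?: "low" | "normal" | "high" }): Promise<void>;
  starEmail(emailId: string): Promise<void>;
}

// Hypothetical helper: logs each context call instead of touching real email
function createRecordingContext(): { context: ListenerContext; calls: string[] } {
  const calls: string[] = [];
  const context: ListenerContext = {
    notify: async (message, options) => {
      calls.push(`notify:${options?.priority ?? "normal"}:${message}`);
    },
    starEmail: async emailId => {
      calls.push(`star:${emailId}`);
    }
  };
  return { context, calls };
}

// Shortened handler: one sender, one keyword
async function handler(email: Email, context: ListenerContext): Promise<void> {
  if (!email.from.includes("boss@company.com")) return;
  if (!email.subject.toLowerCase().includes("urgent")) return;
  await context.notify(email.subject, { priority: "high" });
  await context.starEmail(email.messageId);
}

// Hypothetical: runs the handler once and returns the recorded calls in order
async function runExample(from: string): Promise<string[]> {
  const { context, calls } = createRecordingContext();
  await handler({ messageId: "m1", from, subject: "URGENT: review" }, context);
  return calls;
}
```

`runExample("boss@company.com")` records a high-priority notification followed by a star, while any other sender records nothing.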

### 2. Listener with Complex Logic

```typescript
// agent/custom_scripts/listeners/smart-urgent-detector.ts
import type { ListenerConfig, Email, ListenerContext } from "../types";

export const config: ListenerConfig = {
  id: "smart_urgent_detector",
  name: "Smart Urgency Detection",
  description: "Uses multiple signals to detect urgent emails",
  enabled: true,
  event: "email_received"
};

export async function handler(email: Email, context: ListenerContext): Promise<void> {
  const urgencyScore = calculateUrgency(email);

  // Only notify if urgency is high enough
  if (urgencyScore < 6) return;

  const isHighPriority = urgencyScore >= 8;

  await context.notify(
    `${getUrgencyEmoji(urgencyScore)} ${urgencyScore}/10 urgency: ${email.subject}`,
    {
      priority: isHighPriority ? "high" : "normal"
    }
  );

  // Star high-priority emails
  if (isHighPriority) {
    await context.starEmail(email.messageId);
  }
}

function calculateUrgency(email: Email): number {
  let score = 0;

  const subject = email.subject.toLowerCase();
  const body = email.body.toLowerCase();

  // Check subject keywords
  if (subject.includes("urgent")) score += 3;
  if (subject.includes("asap")) score += 3;
  if (subject.includes("critical")) score += 4;
  if (subject.includes("important")) score += 2;
  if (subject.includes("deadline")) score += 2;

  // Check body keywords
  if (body.includes("urgent")) score += 1;
  if (body.includes("immediately")) score += 2;
  if (body.includes("by end of day")) score += 2;
  if (body.includes("deadline")) score += 1;

  // Check sender
  if (email.from.includes("boss@")) score += 2;
  if (email.from.includes("ceo@")) score += 3;

  // Check time sensitivity
  const now = new Date();
  const emailDate = new Date(email.date);
  const hoursAgo = (now.getTime() - emailDate.getTime()) / (1000 * 60 * 60);
  if (hoursAgo < 1) score += 1; // Recently sent

  return Math.min(score, 10);
}

function getUrgencyEmoji(score: number): string {
  if (score >= 9) return "🔴";
  if (score >= 7) return "🟠";
  if (score >= 5) return "🟡";
  return "🟢";
}
```
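The same weights can be written as tables, which makes a score easier to trace and tune. This sketch reuses the weights above; `scoreUrgency` is a hypothetical name, and `now` is passed in (an addition) so the result is deterministic:

```typescript
type Weights = Array<[string, number]>;

const SUBJECT_WEIGHTS: Weights = [
  ["urgent", 3], ["asap", 3], ["critical", 4], ["important", 2], ["deadline", 2]
];
const BODY_WEIGHTS: Weights = [
  ["urgent", 1], ["immediately", 2], ["by end of day", 2], ["deadline", 1]
];
const SENDER_WEIGHTS: Weights = [["boss@", 2], ["ceo@", 3]];

// Adds the weight of every keyword found in the text
function sumMatches(text: string, weights: Weights): number {
  return weights.reduce((sum, [keyword, weight]) => (text.includes(keyword) ? sum + weight : sum), 0);
}

// Hypothetical table-driven variant of calculateUrgency
function scoreUrgency(
  email: { from: string; subject: string; body: string; date: string },
  now: Date
): number {
  const hoursAgo = (now.getTime() - new Date(email.date).getTime()) / (1000 * 60 * 60);
  const score =
    sumMatches(email.subject.toLowerCase(), SUBJECT_WEIGHTS) +
    sumMatches(email.body.toLowerCase(), BODY_WEIGHTS) +
    sumMatches(email.from, SENDER_WEIGHTS) +
    (hoursAgo < 1 ? 1 : 0);
  return Math.min(score, 10); // Cap at 10
}
```

For example, a two-hour-old email from `boss@company.com` with subject "URGENT: deadline moved" and body "Please reply immediately" scores 3 + 2 + 2 + 2 = 9, which clears both the notify threshold (6) and the star threshold (8).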

### 3. Scheduled Daily Summary

```typescript
// agent/custom_scripts/listeners/daily-summary.ts
import type { ListenerConfig, ListenerContext } from "../types";
import { EmailAPI } from "../../email-api";

export const config: ListenerConfig = {
  id: "daily_summary",
  name: "Daily Email Summary",
  description: "Shows a summary of unread emails every morning at 9am",
  enabled: true,
  event: "scheduled_time"
  // Schedule with cron: "0 9 * * *" in scheduler configuration
};

export async function handler(
  data: { timestamp: Date },
  context: ListenerContext
): Promise<void> {
  const api = new EmailAPI();

  // Fetch unread emails
  const unread = await api.searchEmails({
    gmailQuery: "is:unread",
    limit: 100
  });

  // Categorize emails
  const urgent = unread.filter(e =>
    e.subject.toLowerCase().includes("urgent") ||
    e.subject.toLowerCase().includes("asap") ||
    e.from.includes("boss@company.com")
  );

  const newsletters = unread.filter(e =>
    e.from.includes("newsletter") ||
    e.from.includes("noreply") ||
    e.subject.includes("unsubscribe")
  );

  const hasAttachments = unread.filter(e => e.hasAttachments);

  const other = unread.length - urgent.length - newsletters.length;

  // Build summary message
  const parts = [`☀️ Good morning! You have ${unread.length} unread emails`];

  if (urgent.length > 0) parts.push(`\n• ${urgent.length} urgent 🚨`);
  if (other > 0) parts.push(`\n• ${other} regular 📬`);
  if (hasAttachments.length > 0) parts.push(`\n• ${hasAttachments.length} with attachments 📎`);
  if (newsletters.length > 0) parts.push(`\n• ${newsletters.length} newsletters 📰`);

  await context.notify(parts.join(""), {
    priority: urgent.length > 0 ? "high" : "normal"
  });
}
```

### 4. Auto-Archive Listener

```typescript
// agent/custom_scripts/listeners/auto-archive-newsletters.ts
import type { ListenerConfig, Email, ListenerContext } from "../types";

export const config: ListenerConfig = {
  id: "auto_archive_newsletters",
  name: "Auto-Archive Newsletters",
  description: "Automatically archives newsletters and promotional emails",
  enabled: true,
  event: "email_received"
};

export async function handler(email: Email, context: ListenerContext): Promise<void> {
  const from = email.from.toLowerCase();
  const subject = email.subject.toLowerCase();

  // Filter for newsletters
  const isNewsletter =
    from.includes("newsletter") ||
    from.includes("noreply") ||
    from.includes("no-reply") ||
    subject.includes("unsubscribe");

  if (!isNewsletter) return;

  // Auto-archive and mark as read
  try {
    await context.archiveEmail(email.messageId);
    await context.markAsRead(email.messageId);

    // Optional notification (or remove for silent archiving)
    await context.notify(`📦 Auto-archived newsletter: "${email.subject}"`, {
      priority: "low"
    });
  } catch (error) {
    console.error("Failed to archive:", error);
  }
}
```

### 5. AI-Powered Email Classification

```typescript
// agent/custom_scripts/listeners/smart-classifier.ts
import type { ListenerConfig, Email, ListenerContext } from "../types";

export const config: ListenerConfig = {
  id: "smart_classifier",
  name: "AI Email Classifier",
  description: "Uses Claude to classify and categorize emails intelligently",
  enabled: true,
  event: "email_received"
};

interface ClassificationResult {
  category: "urgent" | "newsletter" | "personal" | "work" | "spam";
  priority: "high" | "normal" | "low";
  suggestedAction: "archive" | "star" | "label" | "none";
  reasoning: string;
  suggestedLabels?: string[];
}

export async function handler(email: Email, context: ListenerContext): Promise<void> {
  // Use AI to classify the email
  const classification = await context.callAgent<ClassificationResult>({
    prompt: `Classify this email and suggest actions:

From: ${email.from}
Subject: ${email.subject}
Body: ${email.body.substring(0, 500)}

Analyze the email and provide:
1. Category (urgent/newsletter/personal/work/spam)
2. Priority level (high/normal/low)
3. Suggested action (archive/star/label/none)
4. Brief reasoning for your classification
5. Any suggested Gmail labels`,

    schema: {
      type: "object",
      properties: {
        category: {
          type: "string",
          enum: ["urgent", "newsletter", "personal", "work", "spam"]
        },
        priority: {
          type: "string",
          enum: ["high", "normal", "low"]
        },
        suggestedAction: {
          type: "string",
          enum: ["archive", "star", "label", "none"]
        },
        reasoning: { type: "string" },
        suggestedLabels: {
          type: "array",
          items: { type: "string" }
        }
      },
      required: ["category", "priority", "suggestedAction", "reasoning"]
    },

    model: "haiku" // Fast classification
  });

  // Act on classification
  if (classification.category === "spam") {
    await context.archiveEmail(email.messageId);
    await context.addLabel(email.messageId, "spam");
    return; // Don't notify for spam
  }

  if (classification.suggestedAction === "star") {
    await context.starEmail(email.messageId);
  }

  if (classification.suggestedLabels) {
    for (const label of classification.suggestedLabels) {
      await context.addLabel(email.messageId, label);
    }
  }

  // Notify if important
  if (classification.priority === "high") {
    await context.notify(
      `${classification.category.toUpperCase()}: ${email.subject}\n${classification.reasoning}`,
      {
        priority: "high"
      }
    );
  }
}
```
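The prompt includes text written by the sender, so `suggestedLabels` may contain arbitrary or sender-influenced values. One option is to filter them against an allowlist before calling `addLabel`. A minimal sketch; `safeLabels`, the label names, and the cap of three are all assumptions:

```typescript
// Assumption: example label names, to be replaced with the mailbox's real labels
const ALLOWED_LABELS = new Set(["finance", "travel", "meetings", "receipts"]);

// Hypothetical helper: keeps known labels only, normalized, deduplicated, and capped
function safeLabels(suggested: unknown, max = 3): string[] {
  if (!Array.isArray(suggested)) return [];

  const normalized = suggested
    .filter((label): label is string => typeof label === "string")
    .map(label => label.trim().toLowerCase())
    .filter(label => ALLOWED_LABELS.has(label));

  return Array.from(new Set(normalized)).slice(0, max);
}
```

The labeling loop would iterate over `safeLabels(classification.suggestedLabels)`, which also covers the case where the field is missing.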

### 6. Meeting Request Extractor

```typescript
// agent/custom_scripts/listeners/meeting-extractor.ts
import type { ListenerConfig, Email, ListenerContext } from "../types";

export const config: ListenerConfig = {
  id: "meeting_extractor",
  name: "Meeting Request Extractor",
  description: "Extracts meeting details from emails and creates calendar events",
  enabled: true,
  event: "email_received"
};

interface MeetingDetails {
  isMeetingRequest: boolean;
  title?: string;
  date?: string;
  time?: string;
  duration?: string;
  location?: string;
  attendees?: string[];
  agenda?: string;
}

export async function handler(email: Email, context: ListenerContext): Promise<void> {
  // Only process emails that might contain meeting requests
  const subject = email.subject.toLowerCase();
  const hasMeetingKeywords =
    subject.includes("meeting") ||
    subject.includes("schedule") ||
    subject.includes("call") ||
    subject.includes("sync");

  if (!hasMeetingKeywords) return;

  // Use AI to extract meeting details
  const details = await context.callAgent<MeetingDetails>({
    prompt: `Analyze this email and extract meeting/call details if present:

Subject: ${email.subject}
Body: ${email.body}

Extract:
- Is this a meeting request?
- Meeting title/topic
- Date and time
- Duration
- Location (physical or video link)
- Attendees mentioned
- Agenda or discussion topics`,

    schema: {
      type: "object",
      properties: {
        isMeetingRequest: { type: "boolean" },
        title: { type: "string" },
        date: { type: "string" },
        time: { type: "string" },
        duration: { type: "string" },
        location: { type: "string" },
        attendees: {
          type: "array",
          items: { type: "string" }
        },
        agenda: { type: "string" }
      },
      required: ["isMeetingRequest"]
    },

    model: "sonnet" // Better understanding for extraction
  });

  if (!details.isMeetingRequest) return;

  // Format meeting details for notification
  const meetingInfo = [
    `📅 Meeting: ${details.title || "Untitled"}`,
    details.date && `Date: ${details.date}`,
    details.time && `Time: ${details.time}`,
    details.location && `Location: ${details.location}`
  ]
    .filter(Boolean)
    .join("\n");

  await context.notify(meetingInfo, {
    priority: "high"
  });

  // Label for easy finding
  await context.addLabel(email.messageId, "meetings");
  await context.starEmail(email.messageId);
}
```

### 7. Package Tracking Listener

```typescript
// agent/custom_scripts/listeners/package-tracking.ts
import type { ListenerConfig, Email, ListenerContext } from "../types";

export const config: ListenerConfig = {
  id: "package_tracking",
  name: "Package Tracking Watcher",
  description: "Alerts when package tracking emails arrive",
  enabled: true,
  event: "email_received"
};

export async function handler(email: Email, context: ListenerContext): Promise<void> {
  // Filter for package tracking emails
  const from = email.from.toLowerCase();
  const subject = email.subject.toLowerCase();

  const isPackageEmail =
    from.includes("amazon.com") ||
    from.includes("fedex.com") ||
    from.includes("ups.com") ||
    from.includes("usps.com");

  const hasTrackingKeywords =
    subject.includes("shipped") ||
    subject.includes("delivered") ||
    subject.includes("out for delivery") ||
    subject.includes("tracking");

  if (!isPackageEmail || !hasTrackingKeywords) return;

  const trackingNumber = extractTrackingNumber(email.body);
  const status = extractStatus(email.subject);
  const carrier = extractCarrier(email.from);

  const emoji = status === "delivered" ? "📦✅" : "📦";

  await context.notify(
    `${emoji} Package ${status}${carrier ? ` via ${carrier}` : ""}: ${email.subject}`,
    {
      priority: status === "delivered" ? "high" : "normal"
    }
  );
}

function extractTrackingNumber(body: string): string | null {
  // Look for common tracking number patterns
  const patterns = [
    /\b[0-9]{10,}\b/,           // Generic long number
    /\b1Z[A-Z0-9]{16}\b/,       // UPS
    /\b[0-9]{12,22}\b/          // FedEx
  ];

  for (const pattern of patterns) {
    const match = body.match(pattern);
    if (match) return match[0];
  }

  return null;
}

function extractStatus(subject: string): string {
  const lower = subject.toLowerCase();
  if (lower.includes("delivered")) return "delivered";
  if (lower.includes("out for delivery")) return "out for delivery";
  if (lower.includes("shipped")) return "shipped";
  if (lower.includes("label created")) return "label created";
  return "updated";
}

function extractCarrier(from: string): string | null {
  if (from.includes("ups.com")) return "UPS";
  if (from.includes("fedex.com")) return "FedEx";
  if (from.includes("usps.com")) return "USPS";
  if (from.includes("amazon.com")) return "Amazon";
  return null;
}
```

## ListenersManager Implementation

```typescript
// ccsdk/listeners-manager.ts
import { readdir, watch } from "fs/promises";
import { join } from "path";
import type {
  ListenerConfig,
  ListenerModule,
  ListenerContext,
  NotifyOptions,
  SubagentOptions,
  EventType
} from "../agent/custom_scripts/types";

export class ListenersManager {
  private listenersDir = join(process.cwd(), "agent/custom_scripts/listeners");
  private listeners: Map<string, ListenerModule> = new Map();
  private emailApi: any; // Inject your EmailAPI instance
  private notificationCallback?: (notification: any) => void;

  constructor(emailApi: any, notificationCallback?: (notification: any) => void) {
    this.emailApi = emailApi;
    this.notificationCallback = notificationCallback;
  }

  /**
   * Load all listener files from the listeners directory
   */
  async loadAllListeners(): Promise<ListenerConfig[]> {
    this.listeners.clear();

    try {
      const files = await readdir(this.listenersDir);

      for (const file of files) {
        if (file.endsWith(".ts") && !file.startsWith("_")) {
          await this.loadListener(file);
        }
      }
    } catch (error) {
      console.error("Error loading listeners:", error);
    }

    return Array.from(this.listeners.values()).map(l => l.config);
  }

  /**
   * Load a single listener file
   */
  private async loadListener(filename: string) {
    try {
      const filePath = join(this.listenersDir, filename);
      const module = await import(`${filePath}?t=${Date.now()}`);

      if (module.config && module.handler) {
        if (module.config.enabled) {
          this.listeners.set(module.config.id, {
            config: module.config,
            handler: module.handler
          });
          console.log(`Loaded listener: ${module.config.id}`);
        } else {
          console.log(`Skipped disabled listener: ${module.config.id}`);
        }
      }
    } catch (error) {
      console.error(`Error loading listener ${filename}:`, error);
    }
  }

  /**
   * Create a context object for a listener execution
   */
  private createContext(listenerConfig: ListenerConfig): ListenerContext {
    return {
      notify: async (message: string, options?: NotifyOptions) => {
        if (this.notificationCallback) {
          this.notificationCallback({
            type: "listener_notification",
            listenerId: listenerConfig.id,
            listenerName: listenerConfig.name,
            priority: options?.priority || "normal",
            message,
            timestamp: new Date().toISOString()
          });
        }
      },

      archiveEmail: async (emailId: string) => {
        await this.emailApi.archiveEmail(emailId);
      },

      starEmail: async (emailId: string) => {
        await this.emailApi.starEmail(emailId);
      },

      unstarEmail: async (emailId: string) => {
        await this.emailApi.unstarEmail(emailId);
      },

      markAsRead: async (emailId: string) => {
        await this.emailApi.markAsRead(emailId);
      },

      markAsUnread: async (emailId: string) => {
        await this.emailApi.markAsUnread(emailId);
      },

      addLabel: async (emailId: string, label: string) => {
        await this.emailApi.addLabel(emailId, label);
      },

      removeLabel: async (emailId: string, label: string) => {
        await this.emailApi.removeLabel(emailId, label);
      },

      callAgent: async <T = any>(options: SubagentOptions<T>): Promise<T> => {
        const Anthropic = require("@anthropic-ai/sdk");
        const anthropic = new Anthropic({
          apiKey: process.env.ANTHROPIC_API_KEY
        });

        const modelMap = {
          opus: "claude-opus-4-20250514",
          sonnet: "claude-sonnet-4-20250514",
          haiku: "claude-3-5-haiku-20241022"
        };

        const model = modelMap[options.model || "haiku"];

        const response = await anthropic.messages.create({
          model,
          max_tokens: 4096,
          messages: [
            {
              role: "user",
              content: options.prompt
            }
          ],
          tools: [
            {
              name: "respond",
              description: "Respond with structured data matching the schema",
              input_schema: options.schema
            }
          ],
          tool_choice: { type: "tool", name: "respond" }
        });

        // Extract structured response from tool use
        const toolUse = response.content.find((block) => block.type === "tool_use");
        if (!toolUse || toolUse.type !== "tool_use") {
          throw new Error("Agent did not return structured response");
        }

        return toolUse.input as T;
      }
    };
  }

  /**
   * Check if an event matches any listeners and execute handlers
   */
  async checkEvent(event: EventType, data: any): Promise<void> {
    for (const [id, listener] of this.listeners) {
      // Check if event type matches
      if (listener.config.event !== event) continue;

      try {
        console.log(`Executing listener: ${id}`);
        const context = this.createContext(listener.config);
        await listener.handler(data, context);
      } catch (error) {
        console.error(`Listener ${id} failed:`, error);
        // Continue with other listeners, don't fail entire sync
      }
    }
  }

  /**
   * Get the configs of all loaded listeners (disabled ones are never loaded)
   */
  getAllListeners(): ListenerConfig[] {
    return Array.from(this.listeners.values()).map(l => l.config);
  }

  /**
   * Get a specific listener by ID
   */
  getListener(id: string): ListenerModule | undefined {
    return this.listeners.get(id);
  }

  /**
   * Watch for file changes and reload listeners.
   * Loops until the watcher ends or throws, so callers should not await it.
   */
  async watchListeners(onChange: (listeners: ListenerConfig[]) => void) {
    try {
      const watcher = watch(this.listenersDir);

      for await (const event of watcher) {
        console.log(`Listener file ${event.eventType}: ${event.filename}`);

        if (event.filename?.endsWith(".ts")) {
          const listeners = await this.loadAllListeners();
          onChange(listeners);
        }
      }
    } catch (error) {
      console.error("Error watching listeners:", error);
    }
  }
}
```
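`checkEvent` awaits handlers one at a time, so a handler that hangs (for example on a slow `callAgent` request) blocks every listener after it and the sync that called it. A possible mitigation is a per-handler deadline. `withTimeout` is a hypothetical helper, not part of the manager above:

```typescript
// Hypothetical helper: rejects if `work` has not settled within `ms` milliseconds
function withTimeout<T>(work: Promise<T>, ms: number, label: string): Promise<T> {
  let timer: ReturnType<typeof setTimeout> | undefined;

  const deadline = new Promise<never>((_, reject) => {
    timer = setTimeout(() => reject(new Error(`${label} timed out after ${ms}ms`)), ms);
  });

  // Clear the timer either way so it doesn't keep the process alive
  return Promise.race([work, deadline]).finally(() => clearTimeout(timer));
}
```

Inside the `try` block, the call would become `await withTimeout(listener.handler(data, context), 30_000, id);`, where 30 seconds is an arbitrary choice. The race only stops the waiting: the handler itself keeps running and may still call context methods later.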

## Integration with Email Sync

```typescript
// In email-api.ts or sync handler
import { ListenersManager } from "../ccsdk/listeners-manager";
import { EmailAPI } from "./email-api";

class EmailSyncService {
  private listenersManager: ListenersManager;
  private emailApi: EmailAPI;
  private clients: WebSocket[] = [];

  constructor() {
    this.emailApi = new EmailAPI();

    // Create listeners manager with notification callback
    this.listenersManager = new ListenersManager(
      this.emailApi,
      (notification) => this.broadcastNotification(notification)
    );
  }

  async initialize() {
    await this.listenersManager.loadAllListeners();
  }

  async syncEmails() {
    const newEmails = await this.fetchNewEmails();

    for (const email of newEmails) {
      // Store in database
      await this.storeEmail(email);

      // Check listeners - they will call context methods as needed
      await this.listenersManager.checkEvent("email_received", email);
    }
  }

  private broadcastNotification(notification: any) {
    // Send to all connected WebSocket clients
    for (const client of this.clients) {
      client.send(JSON.stringify(notification));
    }
  }
}
```
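The sync loop above only emits `email_received`. Events about existing emails could be derived by comparing the stored copy with the freshly fetched one. A sketch for `email_labeled`, assuming the previous version is available from the database; `labeledEvents` is hypothetical and `Email` is trimmed to the fields used:

```typescript
// Trimmed version of the spec's Email type
interface Email {
  messageId: string;
  labels?: string[];
}

// Hypothetical helper: one email_labeled payload per label present now but not before
function labeledEvents(
  previous: Email,
  current: Email
): Array<{ email: Email; label: string }> {
  const before = new Set<string>(previous.labels ?? []);
  return (current.labels ?? [])
    .filter(label => !before.has(label))
    .map(label => ({ email: current, label }));
}
```

Each payload would be passed to `checkEvent("email_labeled", payload)`. Removed labels are ignored, since the spec defines no event for them.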

## WebSocket Integration

### Message Types

Sent when a listener calls `context.notify()`:

```typescript
// Server → Client
{
  type: "listener_notification",
  listenerId: string,
  listenerName: string,
  priority: "low" | "normal" | "high",
  message: string,
  email?: {
    id: string,
    from: string,
    subject: string
  },
  timestamp: string
}
```

Broadcast the current list of active listeners:

```typescript
// Server → Client
{
  type: "listeners_update",
  listeners: ListenerConfig[]
}
```

Enable or disable a listener:

```typescript
// Client → Server
{
  type: "listener_toggle",
  listenerId: string,
  enabled: boolean
}
```
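The server side of `listener_toggle` is not specified. One way to handle it is to validate the raw message, update the matching config, and answer with a `listeners_update`. `parseToggle` and `applyToggle` are hypothetical. The sketch assumes the server keeps configs for disabled listeners too, which `loadListener` does not currently do:

```typescript
// Trimmed version of the spec's ListenerConfig
interface ListenerConfig {
  id: string;
  enabled: boolean;
}
interface ListenerToggle {
  type: "listener_toggle";
  listenerId: string;
  enabled: boolean;
}

// Hypothetical helper: returns null for malformed JSON or any other message shape
function parseToggle(raw: string): ListenerToggle | null {
  let message: unknown;
  try {
    message = JSON.parse(raw);
  } catch {
    return null;
  }
  if (typeof message !== "object" || message === null) return null;

  const { type, listenerId, enabled } = message as Record<string, unknown>;
  if (type !== "listener_toggle") return null;
  if (typeof listenerId !== "string" || typeof enabled !== "boolean") return null;
  return { type: "listener_toggle", listenerId, enabled };
}

// Hypothetical helper: builds the broadcast without mutating the input configs
function applyToggle(configs: ListenerConfig[], toggle: ListenerToggle) {
  return {
    type: "listeners_update" as const,
    listeners: configs.map(config =>
      config.id === toggle.listenerId ? { ...config, enabled: toggle.enabled } : config
    )
  };
}
```

A toggle held only in memory would be lost on the next reload, because `enabled` is read again from the listener file; persisting overrides separately avoids that.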

## Frontend Integration

### Notification Component

```typescript
// client/components/ListenerNotification.tsx
interface ListenerNotificationProps {
  notification: {
    listenerId: string;
    listenerName: string;
    priority: "low" | "normal" | "high";
    message: string;
    email?: { id: string; from: string; subject: string };
    timestamp: string;
  };
}

export function ListenerNotification({ notification }: ListenerNotificationProps) {
  const priorityColors = {
    low: "bg-gray-100 border-gray-300",
    normal: "bg-blue-100 border-blue-300",
    high: "bg-red-100 border-red-300"
  };

  return (
    <div className={`p-4 border-l-4 rounded ${priorityColors[notification.priority]}`}>
      <div className="flex items-center justify-between">
        <div className="flex-1">
          <div className="text-xs text-gray-500">{notification.listenerName}</div>
          <div className="mt-1">{notification.message}</div>
        </div>
        <div className="text-xs text-gray-400">
          {new Date(notification.timestamp).toLocaleTimeString()}
        </div>
      </div>
    </div>
  );
}
```

### Listeners Panel

```typescript
// client/components/ListenersPanel.tsx
export function ListenersPanel({ listeners }: { listeners: ListenerConfig[] }) {
  const [enabledMap, setEnabledMap] = useState<Record<string, boolean>>({});

  const toggleListener = (id: string) => {
    const newEnabled = !enabledMap[id];
    setEnabledMap({ ...enabledMap, [id]: newEnabled });

    // Send to server
    ws.send(JSON.stringify({
      type: "listener_toggle",
      listenerId: id,
      enabled: newEnabled
    }));
  };

  return (
    <div className="listeners-panel">
      <h3>Active Listeners</h3>
      <div className="space-y-2">
        {listeners.map(listener => (
          <div key={listener.id} className="flex items-center justify-between p-2 border rounded">
            <div>
              <div className="font-medium">{listener.name}</div>
              {listener.description && (
                <div className="text-sm text-gray-500">{listener.description}</div>
              )}
            </div>
            <button
              onClick={() => toggleListener(listener.id)}
              className={`px-3 py-1 rounded ${
                listener.enabled ? "bg-green-500" : "bg-gray-300"
              }`}
            >
              {listener.enabled ? "Enabled" : "Disabled"}
            </button>
          </div>
        ))}
      </div>
    </div>
  );
}
```
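Both components need state fed from the WebSocket. A pure reducer over the two server message types is one way to supply it. In this sketch, `listenerReducer`, `ListenerState`, and the cap of 50 notifications are assumptions, and the message types are trimmed:

```typescript
interface ListenerSummary {
  id: string;
  name: string;
  enabled: boolean;
}
interface NotificationMessage {
  type: "listener_notification";
  listenerId: string;
  message: string;
}
type ServerMessage =
  | NotificationMessage
  | { type: "listeners_update"; listeners: ListenerSummary[] };

// Hypothetical client state shared by the two components
interface ListenerState {
  listeners: ListenerSummary[];
  notifications: NotificationMessage[];
}

const MAX_NOTIFICATIONS = 50; // Assumption: arbitrary cap

function listenerReducer(state: ListenerState, message: ServerMessage): ListenerState {
  switch (message.type) {
    case "listeners_update":
      // The server's list replaces the local one
      return { ...state, listeners: message.listeners };
    case "listener_notification":
      // Newest first, dropping the oldest beyond the cap
      return {
        ...state,
        notifications: [message, ...state.notifications].slice(0, MAX_NOTIFICATIONS)
      };
    default:
      // Other message types on the same socket leave the state unchanged
      return state;
  }
}
```

A parent component could pass it to React's `useReducer` and dispatch each parsed message from the socket's `message` event.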

## Agent Workflow

### How the Agent Creates Listeners

1. **User request**: "Let me know immediately when boss sends urgent emails"

2. **Agent writes listener file**:

```typescript
// Agent uses Write tool to create:
// agent/custom_scripts/listeners/boss-urgent.ts

import type { ListenerConfig, Email, ListenerContext } from "../types";

export const config: ListenerConfig = {
  id: "boss_urgent",
  name: "Boss Urgent Watcher",
  enabled: true,
  event: "email_received"
};

export async function handler(email: Email, context: ListenerContext): Promise<void> {
  // Filter for boss emails with urgent keywords
  if (!email.from.includes("boss@company.com")) return;

  const subject = email.subject.toLowerCase();
  if (!subject.includes("urgent") && !subject.includes("asap")) return;

  // Notify
  await context.notify(`Urgent from boss: ${email.subject}`, {
    priority: "high"
  });

  // Star for later
  await context.starEmail(email.messageId);
}
```

3. **Backend detects the new file** via the file watcher
4. **`ListenersManager` loads the listener**
5. **Listener is registered** for `email_received` events
6. **Next email sync triggers the listener** with the event data and context
7. **Handler filters the email and calls context methods** (`notify`, `starEmail`, etc.)
8. **Frontend receives the notification** and displays it with actions
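
Steps 5 through 7 can be sketched in memory, without a file watcher or mail connection. The types are trimmed to the fields used here, and `registry`, `dispatch`, and `recordingContext` are hypothetical stand-ins for `ListenersManager` internals:

```typescript
// Trimmed versions of the types in agent/custom_scripts/types.ts
interface Email {
  messageId: string;
  from: string;
  subject: string;
}

interface ListenerContext {
  notify(message: string, options?: { priority?: string }): Promise<void>;
  starEmail(emailId: string): Promise<void>;
}

interface Listener {
  config: { id: string; enabled: boolean; event: string };
  handler(email: Email, context: ListenerContext): Promise<void>;
}

// Step 5: register the listener (hypothetical in-memory registry)
const registry = new Map<string, Listener>();
registry.set("boss_urgent", {
  config: { id: "boss_urgent", enabled: true, event: "email_received" },
  async handler(email, context) {
    // Step 7: filter, then call context methods
    if (!email.from.includes("boss@company.com")) return;
    const subject = email.subject.toLowerCase();
    if (!subject.includes("urgent") && !subject.includes("asap")) return;
    await context.notify(`Urgent from boss: ${email.subject}`, { priority: "high" });
    await context.starEmail(email.messageId);
  }
});

// Step 6: run every enabled listener registered for the event
async function dispatch(event: string, email: Email, context: ListenerContext): Promise<void> {
  for (const listener of registry.values()) {
    if (listener.config.enabled && listener.config.event === event) {
      await listener.handler(email, context);
    }
  }
}

// Hypothetical context that records calls instead of touching a mailbox
function recordingContext(calls: string[]): ListenerContext {
  return {
    async notify(message) { calls.push(`notify:${message}`); },
    async starEmail(emailId) { calls.push(`star:${emailId}`); }
  };
}

// Usage example:
const calls: string[] = [];
dispatch(
  "email_received",
  { messageId: "m1", from: "boss@company.com", subject: "ASAP: budget" },
  recordingContext(calls)
).then(() => console.log(calls.join(", ")));
// notify:Urgent from boss: ASAP: budget, star:m1
```

A recording context like this is also a convenient way to test a handler's filtering logic before enabling it.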

### Agent System Prompt Addition

```markdown
You have the ability to create event listeners that monitor for specific conditions.

To create a listener:
1. Use the Write tool to create a TypeScript file in `agent/custom_scripts/listeners/`
2. Export a `config` object and `handler` function
3. The listener will automatically activate

Example:
```typescript
import type { ListenerConfig, Email, ListenerContext } from "../types";

export const config: ListenerConfig = {
  id: "unique_id",
  name: "Listener Name",
  enabled: true,
  event: "email_received"
};

export async function handler(email: Email, context: ListenerContext): Promise<void> {
  // Filter in handler
  if (!email.from.includes("example@email.com")) return;

  // Call context methods to make things happen
  await context.notify("Notification message", {
    priority: "high"
  });

  await context.starEmail(email.messageId);
  await context.markAsRead(email.messageId);
}
```

Available events:
- email_received: New email arrives
- email_sent: User sends an email
- email_starred: Email is starred
- email_archived: Email is archived
- email_labeled: Label added to email
- scheduled_time: Time-based (cron)

Available context methods:
- notify(message, options): Show notification to user
- archiveEmail(emailId): Archive an email
- starEmail(emailId): Star an email
- unstarEmail(emailId): Remove star from email
- markAsRead(emailId): Mark as read
- markAsUnread(emailId): Mark as unread
- addLabel(emailId, label): Add Gmail label
- removeLabel(emailId, label): Remove Gmail label
- callAgent<T>(options): Call Claude with a prompt and get structured response

The callAgent method allows listeners to use AI for complex analysis:
```typescript
const result = await context.callAgent<ResultType>({
  prompt: "Your prompt here with email content",
  schema: {
    type: "object",
    properties: {
      field: { type: "string" }
    },
    required: ["field"]
  },
  model: "haiku" // or "sonnet" or "opus"
});
```

Handlers should filter emails and perform actions as needed.
```

## Error Handling

### Handler Errors

```typescript
// In ListenersManager.checkEvent()
try {
  console.log(`Executing listener: ${id}`);
  const context = this.createContext(listener.config);
  await listener.handler(data, context);
} catch (error) {
  console.error(`Listener ${id} failed:`, error);
  // Continue with other listeners, don't fail entire sync
}
```
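
To see the isolation in a full loop, here is a minimal sketch, assuming listeners run one after another. `runIsolated` is a hypothetical helper, and returning the failed ids is an addition for illustration:

```typescript
type Handler = (data: unknown) => Promise<void>;

/** Hypothetical helper: runs every handler and returns the ids that threw */
async function runIsolated(handlers: Map<string, Handler>, data: unknown): Promise<string[]> {
  const failed: string[] = [];
  for (const [id, handler] of handlers) {
    try {
      // The await must be inside the try, or a rejected promise escapes the catch
      await handler(data);
    } catch (error) {
      console.error(`Listener ${id} failed:`, error);
      failed.push(id);
    }
  }
  return failed;
}

// Usage example: the second handler still runs after the first one throws
const handlers = new Map<string, Handler>([
  ["broken", async () => { throw new Error("boom"); }],
  ["healthy", async () => { console.log("healthy ran"); }]
]);
runIsolated(handlers, {}).then(failed => console.log(failed.join(","))); // broken
```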

### Context Method Errors

Handlers should catch errors thrown by context methods:

```typescript
export async function handler(email: Email, context: ListenerContext): Promise<void> {
  if (!email.from.includes("important@email.com")) return;

  try {
    await context.archiveEmail(email.messageId);
    await context.notify("Email archived successfully");
  } catch (error) {
    console.error("Failed to archive email:", error);
    await context.notify("Failed to archive email", { priority: "low" });
  }
}
```
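
When a handler performs several independent actions, one failure should not skip the rest. One possible pattern is a small wrapper around each call; `attempt`, `starAndLabel`, and the `"Important"` label are hypothetical, and the context type is trimmed to the two methods used:

```typescript
// Trimmed context: only the methods this sketch calls
interface ActionContext {
  starEmail(emailId: string): Promise<void>;
  addLabel(emailId: string, label: string): Promise<void>;
}

/** Hypothetical helper: logs a failure and reports success as a boolean */
async function attempt(action: string, run: () => Promise<void>): Promise<boolean> {
  try {
    await run();
    return true;
  } catch (error) {
    console.error(`${action} failed:`, error);
    return false;
  }
}

/** Hypothetical handler body: each action runs even if the previous one failed */
async function starAndLabel(emailId: string, context: ActionContext) {
  const starred = await attempt("starEmail", () => context.starEmail(emailId));
  const labeled = await attempt("addLabel", () => context.addLabel(emailId, "Important"));
  return { starred, labeled };
}

// Usage example: starring fails, labeling still succeeds
const flakyContext: ActionContext = {
  async starEmail() { throw new Error("connection lost"); },
  async addLabel() {}
};
starAndLabel("m1", flakyContext).then(result => console.log(JSON.stringify(result)));
// {"starred":false,"labeled":true}
```

Keep a single `try` block instead when later actions depend on earlier ones succeeding.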

### Invalid Listener Files

```typescript
try {
  const module = await import(filePath);
  if (!module.config || !module.handler) {
    console.error(`Invalid listener ${filename}: missing config or handler`);
    return;
  }
  // Load listener...
} catch (error) {
  console.error(`Failed to load ${filename}:`, error);
  // Continue loading other listeners
}
```
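
A presence check still accepts a `config` with a missing id or an unknown event name, and type annotations do not help if the file is loaded without type checking. A stricter check might look like this sketch, which assumes the six events listed in the agent system prompt are the full set; `findProblems` is a hypothetical helper:

```typescript
// Assumption: these six events are the complete EventType union
const EVENT_TYPES = [
  "email_received",
  "email_sent",
  "email_starred",
  "email_archived",
  "email_labeled",
  "scheduled_time"
];

/** Hypothetical helper: returns an empty array when the module looks valid */
function findProblems(mod: { config?: unknown; handler?: unknown }): string[] {
  const problems: string[] = [];

  if (typeof mod.handler !== "function") {
    problems.push("handler must be a function");
  }
  if (typeof mod.config !== "object" || mod.config === null) {
    problems.push("config must be an object");
    return problems; // Field checks need an object
  }

  const config = mod.config as Record<string, unknown>;
  if (typeof config.id !== "string" || config.id === "") {
    problems.push("config.id must be a non-empty string");
  }
  if (typeof config.name !== "string") {
    problems.push("config.name must be a string");
  }
  if (typeof config.enabled !== "boolean") {
    problems.push("config.enabled must be a boolean");
  }
  if (typeof config.event !== "string" || !EVENT_TYPES.includes(config.event)) {
    problems.push(`unknown event: ${String(config.event)}`);
  }
  return problems;
}

// Usage example:
const problems = findProblems({
  config: { id: "x", name: "X", enabled: true, event: "email_deleted" },
  handler: async () => {}
});
console.log(problems.join("; ")); // unknown event: email_deleted
```

Collecting every problem, rather than stopping at the first, gives the agent one log message it can act on when rewriting the file.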

## Best Practices

1. **Unique IDs**: Use descriptive, unique listener IDs
2. **Clear Names**: Human-readable names for UI display
3. **Early Returns**: Filter early in handler to avoid unnecessary work
4. **Error Handling**: Wrap context method calls in try-catch
5. **Performance**: Keep handler logic fast (< 1 second); filter before calling `callAgent`, since model calls usually take longer
6. **Specific Filters**: Use precise filtering logic to avoid false positives
7. **Notifications**: Only notify when truly important
8. **Actions**: Provide relevant quick actions with notifications
9. **Priority**: Set appropriate priority levels in notify options
10. **File Naming**: Use kebab-case matching listener purpose
11. **Side Effects**: Be mindful of actions - archiving, starring, etc. are permanent
12. **Testing**: Test handlers thoroughly, especially filtering logic
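
Substring filters are a common source of false positives: `"exboss@company.com".includes("boss@company.com")` is true, and "insurgent" contains "urgent". A stricter filter could compare the exact address and match whole words. This sketch assumes `from` is either a bare address or `Name <address>`; `extractAddress` and `isUrgentFromBoss` are hypothetical helpers, and the regex is not a full email header parser:

```typescript
/** Hypothetical helper. Assumption: `from` is "addr" or "Name <addr>" */
function extractAddress(from: string): string {
  // Take the trailing <...> group so brackets in the display name are ignored
  const match = from.match(/<([^<>]+)>\s*$/);
  return (match ? match[1] : from).trim().toLowerCase();
}

/** Hypothetical filter: exact sender match plus whole-word keywords */
function isUrgentFromBoss(email: { from: string; subject: string }): boolean {
  if (extractAddress(email.from) !== "boss@company.com") return false;
  return /\b(urgent|asap)\b/i.test(email.subject);
}

// Usage example:
console.log(isUrgentFromBoss({ from: "Boss <Boss@company.com>", subject: "URGENT: call me" })); // true
console.log(isUrgentFromBoss({ from: "exboss@company.com", subject: "urgent" }));               // false
console.log(isUrgentFromBoss({ from: "boss@company.com", subject: "Insurgent brands" }));       // false
```

Keeping the filter as a pure function also makes it testable without a `ListenerContext`.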

## Scheduled Listeners (Cron)

`scheduled_time` events require a cron scheduler. Store cron expressions separately from the listener files (e.g., in a config file or database), mapped to listener IDs.
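
For the config-file option, a minimal sketch of parsing the stored schedules, assuming a JSON array of `{ listenerId, cron }` entries with one schedule per listener. `parseSchedules` is a hypothetical helper, and it checks structure only, not cron syntax:

```typescript
interface ScheduleConfig {
  listenerId: string;
  cron: string;
}

/** Hypothetical helper. Assumption: the file holds a JSON array of schedules */
function parseSchedules(json: string): ScheduleConfig[] {
  const parsed: unknown = JSON.parse(json);
  if (!Array.isArray(parsed)) {
    throw new Error("Schedules must be an array");
  }

  const seen = new Set<string>();
  return parsed.map((entry, index) => {
    if (typeof entry?.listenerId !== "string" || typeof entry?.cron !== "string") {
      throw new Error(`Schedule ${index} needs string listenerId and cron`);
    }
    // Jobs are keyed by listenerId, so each listener can hold only one schedule
    if (seen.has(entry.listenerId)) {
      throw new Error(`Duplicate schedule for ${entry.listenerId}`);
    }
    seen.add(entry.listenerId);
    return { listenerId: entry.listenerId, cron: entry.cron };
  });
}

// Usage example:
const schedules = parseSchedules('[{"listenerId":"daily_summary","cron":"0 9 * * *"}]');
console.log(schedules[0].cron); // 0 9 * * *
```

The returned array has the shape that `CronScheduler.initialize` accepts.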

```typescript
// ccsdk/cron-scheduler.ts
import cron from "node-cron";
import { ListenersManager } from "./listeners-manager";

interface ScheduleConfig {
  listenerId: string;
  cron: string;
}

export class CronScheduler {
  private jobs: Map<string, cron.ScheduledTask> = new Map();

  /**
   * Initialize scheduler with cron configurations
   * schedules: Array of { listenerId, cron } mappings
   */
  async initialize(
    listenersManager: ListenersManager,
    schedules: ScheduleConfig[]
  ) {
    for (const schedule of schedules) {
      const listener = listenersManager.getListener(schedule.listenerId);

      if (listener && listener.config.event === "scheduled_time") {
        this.scheduleListener(schedule, listenersManager);
      }
    }
  }

  private scheduleListener(schedule: ScheduleConfig, manager: ListenersManager) {
    const job = cron.schedule(schedule.cron, async () => {
      try {
        console.log(`Running scheduled listener: ${schedule.listenerId}`);
        await manager.checkEvent("scheduled_time", {
          timestamp: new Date(),
          cron: schedule.cron
        });
      } catch (error) {
        console.error(`Scheduled listener ${schedule.listenerId} failed:`, error);
      }
    });

    this.jobs.set(schedule.listenerId, job);
    console.log(`Scheduled listener ${schedule.listenerId} with cron: ${schedule.cron}`);
  }

  /**
   * Stop a scheduled job
   */
  stopJob(listenerId: string) {
    const job = this.jobs.get(listenerId);
    if (job) {
      job.stop();
      this.jobs.delete(listenerId);
      console.log(`Stopped scheduled listener: ${listenerId}`);
    }
  }

  /**
   * Stop all scheduled jobs
   */
  stopAll() {
    for (const [id, job] of this.jobs) {
      job.stop();
      console.log(`Stopped scheduled listener: ${id}`);
    }
    this.jobs.clear();
  }
}

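// Usage example (listenersManager is a ListenersManager with its listeners already loaded).
// Times are in the server's local timezone.
const scheduler = new CronScheduler();
await scheduler.initialize(listenersManager, [
  { listenerId: "daily_summary", cron: "0 9 * * *" },  // 9am daily
  { listenerId: "weekly_report", cron: "0 9 * * 1" }   // 9am Mondays
]);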
```
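
If `checkEvent` matches on event type alone, every `scheduled_time` listener runs whenever any job fires, so `weekly_report` would also run on the daily schedule. A minimal sketch of targeted dispatch, passing `schedule.listenerId` alongside the event data; `runScheduled` and the two interfaces are hypothetical:

```typescript
// The event data that scheduled_time handlers receive
interface ScheduledTick {
  timestamp: Date;
  cron?: string;
}

interface ScheduledListener {
  config: { id: string; enabled: boolean; event: string };
  handler: (tick: ScheduledTick) => Promise<void>;
}

/** Hypothetical dispatcher: returns the ids of the listeners it ran */
async function runScheduled(
  listeners: ScheduledListener[],
  listenerId: string,
  tick: ScheduledTick
): Promise<string[]> {
  const ran: string[] = [];
  for (const { config, handler } of listeners) {
    if (!config.enabled || config.event !== "scheduled_time") continue;
    if (config.id !== listenerId) continue; // Another listener's schedule
    await handler(tick);
    ran.push(config.id);
  }
  return ran;
}

// Usage example: the daily tick runs only daily_summary
const scheduled: ScheduledListener[] = ["daily_summary", "weekly_report"].map(id => ({
  config: { id, enabled: true, event: "scheduled_time" },
  handler: async () => {}
}));
runScheduled(scheduled, "daily_summary", {
  timestamp: new Date(),
  cron: "0 9 * * *"
}).then(ran => console.log(ran.join(","))); // daily_summary
```

Matching on the id rather than the cron string also keeps two listeners that share an expression from each running twice.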

## Future Enhancements

- Listener categories/grouping
- Listener execution history/logs
- Conditional chaining (listener triggers another listener)
- Rate limiting for high-frequency events
- Listener testing/simulation mode
- Listener analytics (trigger counts, execution times)
- User-level listener management UI
- Listener templates/marketplace
- Multi-condition filters (AND/OR logic)
- Custom event types
