# Email Agent Demo

> ⚠️ **IMPORTANT**: This is a demo application by Anthropic. It is intended for local development only and should NOT be deployed to production or used at scale.

A demo email client, built on Claude and the Claude Code SDK, that showcases AI-powered email management.

## Architecture

![Architecture Diagram](./architecture.png)

## 🔒 Security Warning

**This application should ONLY be run locally on your personal machine.** It:
- Stores email credentials in plain-text environment variables
- Has no authentication or multi-user support
- Is not designed to meet production security standards
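
Because the credentials sit unencrypted in `.env`, it is worth limiting who can read that file and keeping it out of version control. Here is a minimal sketch, assuming a Unix-like shell; `protect_env` is a hypothetical helper, not a script shipped with this repository:

```bash
# Hypothetical helper (not part of this repo): reduce exposure of .env.
protect_env() {
  dir="${1:-.}"  # directory holding .env, defaults to the current one
  [ -f "$dir/.env" ] || { echo "no .env in $dir" >&2; return 1; }

  # Allow only the file's owner to read and write it.
  chmod 600 "$dir/.env"

  # Add .env to .gitignore unless an identical line is already there.
  # The leading newline guards against a file with no trailing newline.
  touch "$dir/.gitignore"
  grep -qxF '.env' "$dir/.gitignore" || printf '\n.env\n' >> "$dir/.gitignore"
}
```

Run `protect_env` from the `email-agent` directory once `.env` exists. This does not encrypt anything, and `.gitignore` has no effect on a file that Git already tracks.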

## Prerequisites

- [Bun](https://bun.sh) runtime (or Node.js 18+)
- An Anthropic API key ([get one here](https://console.anthropic.com))
- An email account with IMAP access enabled
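
To check the runtime requirement before installing, something like the following sketch should work. It assumes any installed Bun version is acceptable, and `node_is_supported` is a hypothetical helper name:

```bash
# Hypothetical helper: succeed if a version string like "v20.11.1" has major >= 18.
node_is_supported() {
  major="${1#v}"        # drop the leading "v"
  major="${major%%.*}"  # keep only the major version number
  [ "$major" -ge 18 ] 2>/dev/null
}

# Assumption: any Bun version will do; otherwise fall back to Node.js 18+.
if command -v bun >/dev/null 2>&1; then
  echo "Found Bun $(bun --version)"
elif command -v node >/dev/null 2>&1 && node_is_supported "$(node --version)"; then
  echo "Found Node.js $(node --version)"
else
  echo "Install Bun or Node.js 18+ first" >&2
fi
```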

## Installation

1. Clone the repository:
   ```bash
   git clone https://github.com/anthropics/sdk-demos.git
   cd sdk-demos/email-agent
   ```

2. Install dependencies:
   ```bash
   bun install
   # or npm install
   ```

3. Create the environment file from the template:
   ```bash
   cp .env.example .env
   ```

4. Add your credentials to `.env` (see the [IMAP Setup Guide](#imap-setup-guide) below)

5. Run the application:
   ```bash
   bun run dev
   # or npm run dev
   ```

6. Open `http://localhost:3000` in your browser
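
If the page does not load, you can check from a second terminal whether the dev server is answering at all. This is a minimal sketch that assumes `curl` is installed; `wait_for_server` and its default of 15 attempts are hypothetical:

```bash
# Hypothetical helper: poll a URL until it returns any HTTP response.
wait_for_server() {
  url="$1"
  tries="${2:-15}"  # assumed default number of attempts
  while [ "$tries" -gt 0 ]; do
    # Without --fail, curl exits 0 for any HTTP status, so this only
    # tests that something is listening and responding.
    if curl --silent --output /dev/null --max-time 2 "$url"; then
      echo "Server is up at $url"
      return 0
    fi
    tries=$((tries - 1))
    sleep 1
  done
  echo "No response from $url" >&2
  return 1
}
```

Call it as `wait_for_server http://localhost:3000`. If it gives up, check the terminal running `bun run dev` for startup errors.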

## IMAP Setup Guide

### Gmail Setup

Gmail requires an **App Password** instead of your regular password:

1. **Enable 2-Factor Authentication** (required for app passwords):
   - Go to [Google Account Security](https://myaccount.google.com/security)
   - Click "2-Step Verification" and follow the setup steps

2. **Generate an App Password**:
   - Go to [Google App Passwords](https://myaccount.google.com/apppasswords)
   - Select "Mail" from the dropdown
   - Select your device (or choose "Other" and name it "Email Agent")
   - Click "Generate"
   - **Copy the 16-character password** (you won't see it again!)

3. **Configure `.env`**:
   ```env
   ANTHROPIC_API_KEY=your-anthropic-api-key
   EMAIL_USER=your-email@gmail.com
   # Use the app password here, NOT your regular password!
   EMAIL_PASSWORD=your-16-char-app-password
   IMAP_HOST=imap.gmail.com
   IMAP_PORT=993
   ```
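
To confirm these settings work independently of the app, you can attempt an IMAP login directly. The sketch below assumes a `curl` build with IMAPS support and unquoted `KEY=value` lines in `.env`; `env_get` and `check_imap` are hypothetical helpers, not part of this repository:

```bash
# Hypothetical helper: print the value of KEY from an env file.
# Assumes unquoted KEY=value lines; strips inline comments and trailing spaces.
env_get() {
  sed -n "s/^$1=//p" "${2:-.env}" \
    | sed -e 's/[[:space:]]#.*$//' -e 's/[[:space:]]*$//' \
    | tail -n 1
}

# Hypothetical helper: verify required keys are set, then try an IMAP login.
check_imap() {
  file="${1:-.env}"
  for key in ANTHROPIC_API_KEY EMAIL_USER EMAIL_PASSWORD IMAP_HOST IMAP_PORT; do
    [ -n "$(env_get "$key" "$file")" ] || { echo "missing $key" >&2; return 1; }
  done

  # Pass credentials through a config on stdin so they stay off curl's
  # command line. Assumes the values contain no quotes or backslashes.
  # An imaps:// URL with no mailbox path asks the server to list folders.
  printf 'user = "%s:%s"\n' \
    "$(env_get EMAIL_USER "$file")" "$(env_get EMAIL_PASSWORD "$file")" \
    | curl --silent --show-error --config - \
        "imaps://$(env_get IMAP_HOST "$file"):$(env_get IMAP_PORT "$file")/"
}
```

Run `check_imap` from the `email-agent` directory. A list of mail folders means the login succeeded; a login error usually points to a mistyped app password or a regular account password used by mistake.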

## Support

This demo application is provided as-is. For help, use the resource that matches your issue:
- **Claude Code SDK**: [SDK Documentation](https://platform.claude.com/docs/en/agent-sdk)
- **Demo Issues**: [GitHub Issues](https://github.com/anthropics/sdk-demos/issues)
- **API Questions**: [Anthropic Support](https://support.anthropic.com)

## License

MIT License. This is sample code for demonstration purposes.

---

Built by Anthropic to demonstrate the [Claude Code SDK](https://github.com/anthropics/claude-code-sdk)