# Accounting Email Listener

An automated Gmail listener that identifies accounting-related emails and labels them as 'finance' for easy organization.

## Features

- 🔍 **Smart Detection**: Automatically identifies accounting-related emails using keywords like:
  - Invoice, Receipt, Payment, Bill, Expense
  - Budget, Tax, Payroll, Financial Statement
  - Reimbursement, Purchase Order, Audit
  - Any other terms listed in `ACCOUNTING_KEYWORDS`

- 🏷️ **Auto-Labeling**: Creates and applies a green 'finance' label to matching emails

- 📊 **Continuous Monitoring**: Runs continuously, checking for new emails every 5 minutes

- 🔄 **Smart Processing**: Tracks processed emails to avoid duplicate labeling
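
A minimal sketch of how detection, labeling, and duplicate tracking could fit together in one pass. The function name, its parameters, and the simplified `{'id', 'subject'}` message shape are hypothetical. `service` is assumed to be an authorized Gmail API client, and the actual script may match on more than the subject line.

```python
def label_accounting_emails(service, messages, keywords, label_id, processed_ids):
    """Hypothetical helper: label unprocessed messages whose subject has a keyword."""
    labeled = []
    for message in messages:  # Assumed shape: {'id': str, 'subject': str}
        if message['id'] in processed_ids:
            continue  # Already labeled on an earlier check

        subject = message['subject'].lower()
        # Case-insensitive substring match; keywords are assumed to be lowercase
        if any(keyword in subject for keyword in keywords):
            service.users().messages().modify(
                userId='me',
                id=message['id'],
                body={'addLabelIds': [label_id]},
            ).execute()
            # Record the ID only after the API call succeeds
            processed_ids.add(message['id'])
            labeled.append(message['id'])
    return labeled
```

Recording the ID after the API call means a failed request is retried on the next check instead of being skipped.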

## Setup Instructions

### 1. Enable Gmail API

1. Go to [Google Cloud Console](https://console.cloud.google.com/)
2. Create a new project or select an existing one
3. Enable the Gmail API:
   - Go to "APIs & Services" > "Library"
   - Search for "Gmail API"
   - Select it and click "Enable"

### 2. Create Credentials

1. In Google Cloud Console:
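   - Go to "APIs & Services" > "Credentials"
   - If prompted, configure the OAuth consent screen and add your Gmail address as a test user
   - Click "Create Credentials" > "OAuth client ID"
   - Choose "Desktop app" as the application type
   - Download the JSON file and save it as `credentials.json`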

2. Place `credentials.json` in this directory
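
To confirm that the downloaded file is the right client type, a quick check like the sketch below can help. It assumes Google's usual layout, in which "Desktop app" clients are stored under an `installed` key and web clients under `web`. The helper name is hypothetical and not part of the listener.

```python
import json


def is_desktop_client(path='credentials.json'):
    """Hypothetical helper: return True if the file looks like a Desktop app client."""
    with open(path, encoding='utf-8') as f:
        config = json.load(f)
    # Assumed layout: Desktop app clients live under 'installed', web clients under 'web'
    client = config.get('installed', {})
    return 'client_id' in client and 'client_secret' in client
```

A `False` result most likely means a different application type was selected.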

### 3. Install Dependencies

```bash
# Make setup script executable
chmod +x setup_listener.sh

# Run setup
./setup_listener.sh
```

Or install them manually:

```bash
# Create virtual environment
python3 -m venv venv

# Activate it
source venv/bin/activate

# Install dependencies
pip install -r requirements.txt
```

## Usage

### Run the Listener

```bash
# Activate virtual environment
source venv/bin/activate

# Run the listener
python accounting_email_listener.py
```

On the first run:
- A browser window opens for Gmail authentication
- Sign in and grant the requested permissions
- The token is saved to `token.pickle` for future runs
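
The first-run behavior above amounts to caching the token on disk. This is a simplified sketch, assuming the token is pickled as the `token.pickle` filename suggests. `load_or_authorize` and the `authorize` callback (standing in for the browser sign-in) are hypothetical names, and refreshing expired tokens is left out.

```python
import os
import pickle


def load_or_authorize(authorize, token_path='token.pickle'):
    """Hypothetical helper: reuse a saved token, or run the sign-in flow once."""
    if os.path.exists(token_path):
        # Later runs: skip the browser and load the cached credentials
        with open(token_path, 'rb') as f:
            return pickle.load(f)

    # First run: `authorize` is assumed to open the browser and return credentials
    credentials = authorize()
    with open(token_path, 'wb') as f:
        pickle.dump(credentials, f)
    return credentials
```

Under this scheme, deleting `token.pickle` forces a fresh sign-in. Only load pickle files you created yourself, since unpickling can execute code.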

### Operating Modes

The script supports two modes:

1. **Continuous Mode** (default): Runs continuously, checking every 5 minutes
2. **Single Run Mode**: Runs once and exits (useful for cron jobs)

To switch modes, edit the `main()` function in `accounting_email_listener.py` so that only the call for the mode you want is uncommented:

```python
# For continuous monitoring (default):
listener.run_continuous(check_interval_minutes=5)

# For single run:
# listener.run_once()
```

### Customization

#### Change Check Interval

Edit the interval in `accounting_email_listener.py`:

```python
listener.run_continuous(check_interval_minutes=10)  # Check every 10 minutes
```

#### Add More Keywords

Add keywords to the `ACCOUNTING_KEYWORDS` list in the script:

```python
ACCOUNTING_KEYWORDS = [
    'invoice', 'receipt', 'payment',
    'your_custom_keyword_here',
    # ...
]
```
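
Short keywords such as `tax` or `bill` can cause false positives if they are matched as plain substrings ("taxi", "billion"). The sketch below shows whole-word matching with a regular expression as one alternative. `KEYWORD_PATTERN`, `is_accounting_text`, and the shortened keyword list are hypothetical, and the script may match keywords differently.

```python
import re

# Shortened example list, not the script's full set
ACCOUNTING_KEYWORDS = ['invoice', 'bill', 'tax', 'purchase order']

# Hypothetical pattern: \b restricts matches to whole words or phrases
KEYWORD_PATTERN = re.compile(
    r'\b(?:' + '|'.join(map(re.escape, ACCOUNTING_KEYWORDS)) + r')\b',
    re.IGNORECASE,
)


def is_accounting_text(text):
    """Hypothetical helper: return True if any keyword appears as a whole word."""
    return KEYWORD_PATTERN.search(text) is not None


print(is_accounting_text('Your TAX documents'))    # True
print(is_accounting_text('Your taxi is outside'))  # False
```

The trade-off is that variants such as `invoices` no longer match unless they are added to the list.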

#### Change Label Color

Modify the color in the `create_or_get_label()` method. The Gmail API accepts only hex values from its predefined label palette:

```python
'color': {
    'backgroundColor': '#16a765',  # Replace with another Gmail-supported hex color
    'textColor': '#ffffff'
}
```
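
For context, this sketch shows where the `color` block could sit in a get-or-create routine built on the Gmail API's `labels().list` and `labels().create` calls. The function name is hypothetical, `service` is assumed to be an authorized Gmail API client, and the real `create_or_get_label()` may differ.

```python
def get_or_create_label_id(service, name='finance'):
    """Hypothetical helper: return the label's ID, creating the label if needed."""
    response = service.users().labels().list(userId='me').execute()
    for label in response.get('labels', []):
        if label['name'] == name:
            return label['id']  # Existing label is reused unchanged

    # Color is only sent when the label is first created
    body = {
        'name': name,
        'color': {'backgroundColor': '#16a765', 'textColor': '#ffffff'},
    }
    created = service.users().labels().create(userId='me', body=body).execute()
    return created['id']
```

If the script follows this pattern, a new color will not affect a `finance` label that already exists. In that case, change the color in Gmail directly.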

## Running as a Background Service

### Option 1: Using nohup

```bash
nohup python accounting_email_listener.py > listener.log 2>&1 &
```

### Option 2: Using screen

```bash
screen -S email-listener

# Inside the screen session:
source venv/bin/activate
python accounting_email_listener.py
# Press Ctrl+A, then D to detach; reattach with: screen -r email-listener
```

### Option 3: Using cron (for periodic checks)

Add to crontab for hourly checks:

```bash
crontab -e

# Add this line:
0 * * * * cd /Users/thariq/code/sdk-demos/email-agent && /usr/bin/python3 accounting_email_listener.py
```

## Files Created

- `token.pickle`: Gmail authentication token (created on the first run)
- `processed_emails.json`: Tracks processed email IDs to avoid duplicates

## Monitoring

The listener provides real-time feedback:

```
[2024-10-29 14:30:00] Checking for accounting emails...
  Found 3 new accounting-related email(s)
  ✓ Labeled: Invoice #12345 - October 2024... from accounting@company.com
  ✓ Labeled: Payment Receipt - Transaction... from payments@service.com
  ✓ Labeled: Monthly Budget Report... from finance@organization.com
  Successfully labeled 3 email(s) as 'finance'

Next check in 5 minutes...
```
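
When the output is redirected to `listener.log`, it can be summarized with a short script. This sketch assumes the log lines keep the wording shown above, and `count_labeled` is a hypothetical helper.

```python
import re

# Assumes the "Successfully labeled N email(s)" wording from the sample output
SUMMARY_LINE = re.compile(r'Successfully labeled (\d+) email')


def count_labeled(log_lines):
    """Hypothetical helper: sum the labeled counts across all checks in a log."""
    total = 0
    for line in log_lines:
        match = SUMMARY_LINE.search(line)
        if match:
            total += int(match.group(1))
    return total
```

An open file object works as the argument, for example `open('listener.log', encoding='utf-8')`.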

## Troubleshooting

### Authentication Issues
- Ensure `credentials.json` is in the same directory as `accounting_email_listener.py`
- If authentication still fails, delete `token.pickle` and run the listener again to re-authenticate

### No Emails Being Labeled
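- Check that the emails contain at least one term from `ACCOUNTING_KEYWORDS`
- Verify that the granted Gmail API permissions allow modifying labels
- Check that the emails fall within the search time window (default: last 7 days)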
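
To test the keyword and time-window checks by hand, you can build an equivalent Gmail search query and paste it into the Gmail search box. This is a sketch using Gmail's `OR` and `newer_than:` operators. `build_search_query` is hypothetical, and the script's own query may be built differently.

```python
def build_search_query(keywords, days=7):
    """Hypothetical helper: match any keyword within the last `days` days."""
    # Quotes keep multi-word keywords together as phrases
    terms = ' OR '.join(f'"{keyword}"' for keyword in keywords)
    return f'({terms}) newer_than:{days}d'


print(build_search_query(['invoice', 'purchase order']))
# ("invoice" OR "purchase order") newer_than:7d
```

If Gmail returns no results for the query, the cause is likely the keywords or the time window rather than permissions.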

### Rate Limiting
- The script waits 0.5 seconds between labeling operations
- If you hit rate limits, increase the delay in the `run_once()` method
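
As an alternative to a longer fixed delay, exponential backoff waits longer only after a request is rejected. This sketch is not the script's current behavior. `call_with_backoff` and `RateLimitError` are hypothetical, with the latter standing in for whatever rate-limit error the API client raises.

```python
import time


class RateLimitError(Exception):
    """Hypothetical placeholder for the API client's rate-limit error."""


def call_with_backoff(operation, max_attempts=5, base_delay=0.5, sleep=time.sleep):
    """Hypothetical helper: retry `operation`, doubling the wait after each failure."""
    for attempt in range(max_attempts):
        try:
            return operation()
        except RateLimitError:
            if attempt == max_attempts - 1:
                raise  # Out of attempts: let the caller handle the error
            sleep(base_delay * 2 ** attempt)  # 0.5s, 1s, 2s, 4s with the defaults
```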

## Security Notes

- `credentials.json` and `token.pickle` contain sensitive data
- Never commit these files to version control
- Add them, along with `processed_emails.json`, to `.gitignore`:

```bash
echo "credentials.json" >> .gitignore
echo "token.pickle" >> .gitignore
echo "processed_emails.json" >> .gitignore
```
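
Running the `echo` commands more than once appends duplicate entries. If that matters, a sketch like this adds only the missing lines. `add_to_gitignore` is a hypothetical helper, and it compares lines literally rather than evaluating glob patterns.

```python
from pathlib import Path


def add_to_gitignore(entries, path='.gitignore'):
    """Hypothetical helper: append entries that are not already listed verbatim."""
    gitignore = Path(path)
    lines = []
    if gitignore.exists():
        lines = gitignore.read_text(encoding='utf-8').splitlines()
    missing = [entry for entry in entries if entry not in lines]
    # Rewrite the file with existing lines first, then the new entries
    gitignore.write_text('\n'.join(lines + missing) + '\n', encoding='utf-8')
    return missing
```

Note that `.gitignore` does not affect files Git already tracks. Use `git rm --cached <file>` to untrack a file that was committed earlier.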

## Stop the Listener

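Press `Ctrl+C` to stop the listener gracefully. It shows the total number of emails processed before exiting. If it is running under `screen`, reattach first; if it was started with `nohup`, send the equivalent signal with `kill -INT <pid>`.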
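
In Python, `Ctrl+C` raises `KeyboardInterrupt`, so the graceful exit could be structured like this sketch. `run_until_interrupted`, the `check_and_wait` callable, and the message text are hypothetical.

```python
def run_until_interrupted(check_and_wait):
    """Hypothetical helper: loop until Ctrl+C, then report the running total."""
    total = 0
    try:
        while True:
            # Assumed to scan once, sleep, and return the number of emails processed
            total += check_and_wait()
    except KeyboardInterrupt:
        print(f'Stopped. Total emails processed: {total}')
    return total
```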

## Support

For issues or questions, check:
- Gmail API error messages in the console
- Google Cloud Console for API quotas
- `processed_emails.json` to see which email IDs are already marked as processed