# UI State and Components Specification

## Overview

This specification defines a system for managing persistent UI state and rendering custom components in the email agent. The system separates **state management** (data) from **rendering** (presentation), allowing actions and listeners to update state while components visualize that state.

### Key Concepts

- **UI State**: Persistent, structured data that represents application state (e.g., expenses, packages, tasks)
- **Components**: React components that render UI state in the chat interface
- **Type Safety**: Full TypeScript support with generics for state typing
- **Real-time Updates**: Components re-render automatically when a change to their state arrives over WebSocket

### Design Goals

1. **Separation of Concerns**: Actions/listeners manipulate data; components handle presentation
2. **Persistence**: UI state survives across sessions
3. **Reusability**: Multiple components can render the same state differently
4. **Real-time**: State updates propagate to all connected clients immediately
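5. **Type Safety**: State and component props are typed with TypeScript generics; action parameters are described by schemas
6. **Extensibility**: Users create custom state types and components by adding files under `agent/custom_scripts/`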

---

## Architecture

```
┌─────────────────────────────────────────────────────────┐
│                     User Interface                      │
│   ┌─────────────┐   ┌─────────────┐   ┌─────────────┐   │
│   │  Component  │   │  Component  │   │  Component  │   │
│   │   (Chart)   │   │   (Table)   │   │ (Timeline)  │   │
│   └──────┬──────┘   └──────┬──────┘   └──────┬──────┘   │
│          │                 │                 │          │
│          └─────────────────┼─────────────────┘          │
│                            │                            │
└────────────────────────────┼────────────────────────────┘
                             │ Read
                    ┌────────▼────────┐
                    │   UI State      │
                    │   (Database)    │
                    └────────▲────────┘
                             │ Write
           ┌─────────────────┼─────────────────┐
           │                 │                 │
    ┌──────┴──────┐   ┌──────┴──────┐   ┌──────┴──────┐
    │   Actions   │   │  Listeners  │   │ Components  │
    │  (Update)   │   │  (Update)   │   │ (Lifecycle) │
    └─────────────┘   └─────────────┘   └─────────────┘
```

---

## 1. UI State System

### 1.1 UI State Definition

UI State is structured data stored in the database with:
- **State ID**: Unique identifier for the state instance (e.g., "financial_dashboard", "task_board:session123")
- **Data**: Strongly-typed object conforming to the template's type
- **Persistence**: Stored in database, accessed via HTTP endpoints
- **Real-time sync**: Updates broadcast to all connected clients via WebSocket

State IDs can include scope suffixes (e.g., `:global`, `:session:{id}`). Actions and listeners choose the suffix at runtime; the template definition does not specify it.
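
One way to keep scoped IDs consistent is to build and parse them in a single place. This is a minimal sketch: `StateScope`, `buildStateId`, and `templateIdOf` are hypothetical names, and it assumes template IDs never contain a colon.

```typescript
// Hypothetical type: the spec names the suffixes but not this union
type StateScope =
  | { kind: 'unscoped' }
  | { kind: 'global' }
  | { kind: 'session'; sessionId: string };

// Hypothetical helper: append the scope suffix to a template ID
function buildStateId(templateId: string, scope: StateScope): string {
  switch (scope.kind) {
    case 'unscoped':
      return templateId;
    case 'global':
      return `${templateId}:global`;
    case 'session':
      return `${templateId}:session:${scope.sessionId}`;
  }
}

// Hypothetical helper: recover the template ID from a state ID
// Assumption: template IDs never contain ':'
function templateIdOf(stateId: string): string {
  const separator = stateId.indexOf(':');
  return separator === -1 ? stateId : stateId.slice(0, separator);
}
```

Recovering the template ID lets the server look up the right `initialState` for a scoped instance such as `task_board:session:123`.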

### 1.2 File Structure

```
agent/custom_scripts/
├── ui-states/
│   ├── financial-dashboard.ts
│   ├── package-tracker.ts
│   ├── task-board.ts
│   └── [custom-state].ts
└── .logs/
    └── ui-states/
        └── {date}.jsonl
```

### 1.3 UI State Template Structure

Each UI state file exports a configuration:

```typescript
import { UIStateTemplate } from '../types';

// Define your state type
interface FinancialDashboardState {
  expenses: Array<{
    id: string;
    amount: number;
    category: string;
    date: string;
    description: string;
    source: string;
  }>;
  income: Array<{
    id: string;
    amount: number;
    source: string;
    date: string;
  }>;
  categories: Record<string, {
    total: number;
    count: number;
  }>;
  monthlyTotals: Record<string, {
    expenses: number;
    income: number;
    net: number;
  }>;
}

export const config: UIStateTemplate<FinancialDashboardState> = {
  id: "financial_dashboard",
  name: "Financial Dashboard",
  description: "Tracks income, expenses, and financial metrics",

  // Initial state when created
  initialState: {
    expenses: [],
    income: [],
    categories: {},
    monthlyTotals: {}
  }
};
```
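
A handler that finds no stored state can fall back to the template's `initialState`, but it should copy it first: `config` is a module-level object, so mutating it directly would leak data into later calls. A minimal sketch, where `getOrInit` and `UIStateReader` are hypothetical names and the state is assumed to be JSON-serializable:

```typescript
interface UIStateTemplate<T = unknown> {
  id: string;
  name: string;
  description?: string;
  initialState: T;
}

// Hypothetical name for the read half of the uiState API
interface UIStateReader {
  get<T>(stateId: string): Promise<T | null>;
}

// Hypothetical helper: return stored state, or a fresh copy of the initial state
async function getOrInit<T>(
  uiState: UIStateReader,
  template: UIStateTemplate<T>,
  stateId: string = template.id
): Promise<T> {
  const stored = await uiState.get<T>(stateId);
  if (stored !== null) {
    return stored;
  }
  // Assumption: state is JSON-serializable, so a JSON round trip is a deep copy
  return JSON.parse(JSON.stringify(template.initialState)) as T;
}
```

This also keeps the empty-state literal in one file instead of repeating it in every action and listener.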

### 1.4 UI State Operations

The UI State context provides two operations:

```typescript
// Get state by ID (returns null if doesn't exist)
uiState.get<T>(stateId: string): Promise<T | null>

// Set/update entire state
uiState.set<T>(stateId: string, data: T): Promise<void>
```

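**Note**: State is stored in the database and accessed via HTTP endpoints. There are no partial updates: actions and listeners read the full state object with `get`, modify it, and write it back with `set`. If two writers interleave these steps for the same state ID, the later `set` overwrites the earlier one.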
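
The sketch below shows one possible shape for these operations, with an in-memory `Map` standing in for the database. The class name, the `onUpdate` broadcast callback, and the `update` method are assumptions; `update` is not part of this spec and is included only to show how read-modify-write cycles could be serialized per state ID.

```typescript
type UpdateListener = (stateId: string, data: unknown) => void;

// Hypothetical in-memory stand-in for a database-backed manager
class InMemoryUIStateManager {
  private rows = new Map<string, string>();
  private queues = new Map<string, Promise<unknown>>();
  private onUpdate: UpdateListener;

  constructor(onUpdate: UpdateListener) {
    this.onUpdate = onUpdate;
  }

  // Rows are stored as JSON, so every caller receives its own copy
  async get<T>(stateId: string): Promise<T | null> {
    const row = this.rows.get(stateId);
    return row === undefined ? null : (JSON.parse(row) as T);
  }

  // Replace the whole state, then notify (e.g., broadcast over WebSocket)
  async set<T>(stateId: string, data: T): Promise<void> {
    this.rows.set(stateId, JSON.stringify(data));
    this.onUpdate(stateId, data);
  }

  // Assumption (not in the spec): run get/modify/set cycles one at a time per ID
  update<T>(stateId: string, modify: (current: T | null) => T): Promise<void> {
    const previous = this.queues.get(stateId) ?? Promise.resolve();
    const next = previous.then(async () => {
      const current = await this.get<T>(stateId);
      await this.set(stateId, modify(current));
    });
    // Swallow errors in the queue so one failed update does not block later ones
    this.queues.set(stateId, next.catch(() => undefined));
    return next;
  }
}
```

The queue only protects writers within one server process; several processes sharing a database would need a transaction or a version check instead.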

---

## 2. Components System

### 2.1 Component Definition

Components are UI rendering specifications that:
- Define what UI state they depend on
- Specify how to render that state
- Can include interactive elements that trigger actions
- Are React components on the frontend
- Are defined as TypeScript/React files

### 2.2 File Structure

```
agent/custom_scripts/
└── components/
    ├── spending-chart.tsx
    ├── package-timeline.tsx
    ├── task-kanban.tsx
    └── [custom-component].tsx

client/components/custom/
└── (dynamically loaded components)
```

### 2.3 Component Template Structure

Each component file exports a configuration and a React component:

```typescript
import { ComponentTemplate } from '../../types';
import React from 'react';

// Import the state type
import { FinancialDashboardState } from '../ui-states/financial-dashboard';

export const config: ComponentTemplate = {
  id: "spending_chart",
  name: "Spending Chart",
  description: "Visualizes expenses over time by category",
  stateId: "financial_dashboard" // Which UI state this component uses
};

// React component receives the entire state
export const Component: React.FC<ComponentProps<FinancialDashboardState>> = ({
  state,
  onAction
}) => {
  const { expenses, categories, monthlyTotals } = state;

  const handleCategoryClick = (category: string) => {
    // Trigger action with parameters
    onAction('filter_by_category', { category });
  };

  return (
    <div className="spending-chart">
      {/* Recharts or other visualization library */}
      <LineChart data={Object.entries(monthlyTotals).map(([month, data]) => ({
        month,
        ...data
      }))}>
        {/* ... */}
      </LineChart>

      <div className="categories">
        {Object.entries(categories).map(([name, data]) => (
          <button
            key={name}
            onClick={() => handleCategoryClick(name)}
          >
            {name}: ${data.total}
          </button>
        ))}
      </div>
    </div>
  );
};
```

### 2.4 Component Context

Components that need backend operations can access them from lifecycle hooks through `ComponentContext`:

```typescript
interface ComponentContext {
  // UI State operations
  uiState: {
    get<T>(stateId: string): Promise<T | null>;
    set<T>(stateId: string, data: T): Promise<void>;
  };

  // Trigger actions
  triggerAction(templateId: string, params: Record<string, unknown>): Promise<ActionResult>;

  // Notifications
  notify(message: string, type?: 'info' | 'success' | 'warning' | 'error'): void;

  // Logging
  log(message: string, data?: Record<string, unknown>): void;
}
```
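
The spec does not name the lifecycle hooks, so the following is only a sketch of a helper function that uses this context. The `backfill_financial_data` action ID is a placeholder, and `ActionResult` is reduced to the two fields used here.

```typescript
// Reduced to the fields this example reads
interface ActionResult {
  success: boolean;
  message: string;
}

interface ComponentContext {
  uiState: {
    get<T>(stateId: string): Promise<T | null>;
    set<T>(stateId: string, data: T): Promise<void>;
  };
  triggerAction(templateId: string, params: Record<string, unknown>): Promise<ActionResult>;
  notify(message: string, type?: 'info' | 'success' | 'warning' | 'error'): void;
  log(message: string, data?: Record<string, unknown>): void;
}

// Example helper: populate the state if it does not exist yet
async function ensureState(stateId: string, context: ComponentContext): Promise<void> {
  const state = await context.uiState.get<unknown>(stateId);
  if (state !== null) {
    context.log('State already exists', { stateId });
    return;
  }

  // 'backfill_financial_data' is a placeholder action ID
  const result = await context.triggerAction('backfill_financial_data', { stateId });
  context.notify(result.message, result.success ? 'success' : 'error');
}
```

Delegating the write to an action keeps data manipulation out of the component, in line with the separation-of-concerns goal.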

### 2.5 Component Manager

The Component Manager loads templates, tracks rendered instances, and handles lifecycle events:

```typescript
class ComponentManager {
  // Load all component templates
  loadAllComponents(): Promise<ComponentTemplate[]>;

  // Hot reload on file changes
  watchComponents(onChange: (components: ComponentTemplate[]) => void): void;

  // Register component instance in chat
  registerInstance(instance: ComponentInstance): void;

  // Get component data (state + config)
  getComponentData(instanceId: string): Promise<ComponentData>;

  // Handle component lifecycle events
  handleLifecycleEvent(event: LifecycleEvent): Promise<void>;

  // Prune old instances
  pruneOldInstances(): void;
}
```
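
The instance-tracking methods (`registerInstance`, `getComponentData`, `pruneOldInstances`) could be implemented roughly as follows. The class name, the `ComponentData` shape, age-based pruning via `maxAgeMs`, and the injectable clock are all assumptions, since the spec does not define them.

```typescript
interface ComponentTemplate {
  id: string;
  name: string;
  description?: string;
  stateId: string;
}

interface ComponentInstance {
  instanceId: string;
  componentId: string;
  stateId: string;
}

// Assumed shape for "state + config"
interface ComponentData {
  config: ComponentTemplate;
  state: unknown;
}

// Hypothetical subset of ComponentManager
class ComponentInstanceRegistry {
  private templates = new Map<string, ComponentTemplate>();
  private entries = new Map<string, { instance: ComponentInstance; createdAt: number }>();
  private getState: (stateId: string) => Promise<unknown>;
  private maxAgeMs: number;
  private now: () => number;

  constructor(
    templates: ComponentTemplate[],
    getState: (stateId: string) => Promise<unknown>,
    maxAgeMs: number,
    now: () => number = () => Date.now()
  ) {
    templates.forEach((template) => this.templates.set(template.id, template));
    this.getState = getState;
    this.maxAgeMs = maxAgeMs;
    this.now = now;
  }

  registerInstance(instance: ComponentInstance): void {
    this.entries.set(instance.instanceId, { instance, createdAt: this.now() });
  }

  async getComponentData(instanceId: string): Promise<ComponentData> {
    const entry = this.entries.get(instanceId);
    const config = entry && this.templates.get(entry.instance.componentId);
    if (!entry || !config) {
      throw new Error(`Unknown instance or template: ${instanceId}`);
    }
    // Use the instance's stateId, which may carry a scope suffix
    return { config, state: await this.getState(entry.instance.stateId) };
  }

  // Assumption: "old" means registered more than maxAgeMs ago
  pruneOldInstances(): void {
    const cutoff = this.now() - this.maxAgeMs;
    this.entries.forEach((entry, id) => {
      if (entry.createdAt < cutoff) {
        this.entries.delete(id);
      }
    });
  }
}
```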

---

## 3. Integration with Actions

### 3.1 Enhanced ActionContext

Add UI state operations to ActionContext:

```typescript
interface ActionContext {
  // Existing methods...
  emailAPI: EmailAPI;
  callAgent: (options: AgentOptions) => Promise<StructuredOutput>;
  notify: (message: string) => void;
  log: (message: string, data?: Record<string, unknown>) => void;
  sendEmail: (params: SendEmailParams) => Promise<void>;
  addUserMessage: (content: string) => void;
  addAssistantMessage: (content: string) => void;
  // ... etc

  // NEW: UI State operations
  uiState: {
    // Get state by ID (returns null if it doesn't exist)
    get<T>(stateId: string): Promise<T | null>;

    // Set/update entire state
    set<T>(stateId: string, data: T): Promise<void>;
  };
}
```

### 3.2 Enhanced ActionResult

Actions can now return component instances to render:

```typescript
interface ActionResult {
  success: boolean;
  message: string;
  data?: Record<string, unknown>;

  // NEW: Components to render
  components?: ComponentInstance[];

  suggestedActions?: ActionInstance[];
  refreshInbox?: boolean;
}

interface ComponentInstance {
  instanceId: string; // Unique ID for this render
  componentId: string; // Component template ID
  stateId: string; // Which UI state instance to bind to
}
```
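
After an action finishes, the server has to turn `components` into the `component_instance` messages defined in section 5.1. A minimal sketch, where `toComponentMessages` is a hypothetical helper:

```typescript
interface ComponentInstance {
  instanceId: string;
  componentId: string;
  stateId: string;
}

// Reduced to the fields relevant here
interface ActionResult {
  success: boolean;
  message: string;
  components?: ComponentInstance[];
}

// Illustrative name for the 'component_instance' message
interface ComponentInstanceMessage {
  type: 'component_instance';
  instance: ComponentInstance;
  sessionId: string;
}

// Hypothetical helper: one message per component
function toComponentMessages(
  result: ActionResult,
  sessionId: string
): ComponentInstanceMessage[] {
  // Results without `components` (all existing actions) produce no messages
  return (result.components ?? [])
    .map((instance) => ({ type: 'component_instance' as const, instance, sessionId }));
}
```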

### 3.3 Example: Action That Updates UI State

```typescript
// agent/custom_scripts/actions/add-expense.ts
import { ActionTemplate, ActionContext, ActionResult } from '../types';
import { FinancialDashboardState } from '../ui-states/financial-dashboard';

export const config: ActionTemplate = {
  id: "add_expense",
  name: "Add Expense",
  description: "Add an expense to the financial dashboard",
  icon: "💰",
  parameterSchema: {
    type: "object",
    properties: {
      amount: { type: "number", description: "Amount in dollars" },
      category: { type: "string", description: "Expense category" },
      description: { type: "string", description: "Description" },
      date: { type: "string", description: "Date (ISO format)" },
      emailId: { type: "string", description: "Source email ID" }
    },
    required: ["amount", "category", "description", "date"]
  }
};

export async function handler(
  params: {
    amount: number;
    category: string;
    description: string;
    date: string;
    emailId?: string;
  },
  context: ActionContext
): Promise<ActionResult> {
  try {
    const stateId = 'financial_dashboard';

    // Get current state (or start from an empty state if none exists)
    let state = await context.uiState.get<FinancialDashboardState>(stateId);
    if (!state) {
      state = {
        expenses: [],
        income: [],
        categories: {},
        monthlyTotals: {}
      };
    }

    // Create expense object
    const expense = {
      id: `exp_${Date.now()}`,
      amount: params.amount,
      category: params.category,
      description: params.description,
      date: params.date,
      source: params.emailId || 'manual'
    };

    // Add to expenses array
    state.expenses.push(expense);

    // Update category totals
    if (!state.categories[params.category]) {
      state.categories[params.category] = { total: 0, count: 0 };
    }
    state.categories[params.category].total += params.amount;
    state.categories[params.category].count += 1;

    // Update monthly totals
    const month = params.date.substring(0, 7); // YYYY-MM
    if (!state.monthlyTotals[month]) {
      state.monthlyTotals[month] = { expenses: 0, income: 0, net: 0 };
    }
    state.monthlyTotals[month].expenses += params.amount;
    state.monthlyTotals[month].net =
      state.monthlyTotals[month].income - state.monthlyTotals[month].expenses;

    // Save updated state
    await context.uiState.set(stateId, state);

    context.log('Added expense', { expense });

    return {
      success: true,
      message: `Added $${params.amount} expense in ${params.category}`,

      // Return component to show updated dashboard
      components: [{
        instanceId: `comp_${Date.now()}`,
        componentId: 'spending_chart',
        stateId
      }]
    };
  } catch (error) {
    context.log('Error adding expense', { error: String(error) });
    return {
      success: false,
      message: `Failed to add expense: ${(error as Error).message}`
    };
  }
}
```
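
The bookkeeping in this handler (append the expense, update category totals, update monthly totals) could be extracted into a pure function that actions and listeners share and that is easy to test. In this sketch `applyExpense` and `addDollars` are hypothetical, and rounding to cents is an added assumption to avoid floating-point drift in the running totals.

```typescript
interface Expense {
  id: string;
  amount: number;
  category: string;
  date: string; // ISO format, starting with YYYY-MM
  description: string;
  source: string;
}

interface FinancialDashboardState {
  expenses: Expense[];
  income: Array<{ id: string; amount: number; source: string; date: string }>;
  categories: Record<string, { total: number; count: number }>;
  monthlyTotals: Record<string, { expenses: number; income: number; net: number }>;
}

// Assumption: amounts are dollars, so sums are rounded to whole cents
function addDollars(a: number, b: number): number {
  return Math.round((a + b) * 100) / 100;
}

// Hypothetical pure update: returns a new state and leaves the input untouched
function applyExpense(
  state: FinancialDashboardState,
  expense: Expense
): FinancialDashboardState {
  const month = expense.date.substring(0, 7); // YYYY-MM
  const category = state.categories[expense.category] ?? { total: 0, count: 0 };
  const totals = state.monthlyTotals[month] ?? { expenses: 0, income: 0, net: 0 };
  const expenses = addDollars(totals.expenses, expense.amount);

  return {
    ...state,
    expenses: [...state.expenses, expense],
    categories: {
      ...state.categories,
      [expense.category]: {
        total: addDollars(category.total, expense.amount),
        count: category.count + 1
      }
    },
    monthlyTotals: {
      ...state.monthlyTotals,
      [month]: { expenses, income: totals.income, net: addDollars(totals.income, -expenses) }
    }
  };
}
```

With this helper, the middle of the handler reduces to `await context.uiState.set(stateId, applyExpense(state, expense))`.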

---

## 4. Integration with Listeners

### 4.1 Enhanced ListenerContext

Add UI state operations to ListenerContext:

```typescript
interface ListenerContext {
  // Existing methods...
  archiveEmail: (emailId: string) => Promise<void>;
  starEmail: (emailId: string) => Promise<void>;
  unstarEmail: (emailId: string) => Promise<void>;
  markAsRead: (emailId: string) => Promise<void>;
  markAsUnread: (emailId: string) => Promise<void>;
  addLabel: (emailId: string, label: string) => Promise<void>;
  removeLabel: (emailId: string, label: string) => Promise<void>;
  callAgent: (options: AgentOptions) => Promise<StructuredOutput>;
  notify: (message: string) => void;
  // ... etc

  // NEW: UI State operations (same as ActionContext)
  uiState: {
    get<T>(stateId: string): Promise<T | null>;
    set<T>(stateId: string, data: T): Promise<void>;
  };
}
```

### 4.2 Enhanced ListenerResult

Listeners can optionally return components; the existing fields are unchanged:

```typescript
interface ListenerResult {
  executed: boolean;
  reason: string;
  actions?: string[]; // Email actions taken

  // NEW: Components to show (if listener wants to notify user visually)
  components?: ComponentInstance[];
}
```

### 4.3 Example: Listener That Updates UI State

```typescript
// agent/custom_scripts/listeners/finance-email-tracker.ts
import { ListenerConfig, ListenerContext, ListenerResult, Email } from '../types';
import { FinancialDashboardState } from '../ui-states/financial-dashboard';

export const config: ListenerConfig = {
  id: "finance_email_tracker",
  name: "Finance Email Tracker",
  description: "Automatically tracks expenses and income from emails",
  enabled: true,
  event: "email_received"
};

interface FinancialClassification {
  isFinancial: boolean;
  confidence: number;
  amount: number;
  category: string;
  type: 'expense' | 'income' | 'other';
  date: string;
  description: string;
}

export async function handler(
  email: Email,
  context: ListenerContext
): Promise<ListenerResult> {
  try {
    // Use AI to classify financial email
    const classification = await context.callAgent({
      prompt: `Analyze this email and extract financial information:
Subject: ${email.subject}
From: ${email.from}
Body: ${email.bodyText?.substring(0, 1000)}

Is this a financial email (receipt, invoice, payment confirmation)?
If yes, extract: amount, category, type (expense/income), date.`,
      schema: {
        type: "object",
        properties: {
          isFinancial: { type: "boolean" },
          confidence: { type: "number" },
          amount: { type: "number" },
          category: { type: "string" },
          type: { type: "string", enum: ["expense", "income", "other"] },
          date: { type: "string" },
          description: { type: "string" }
        },
        required: ["isFinancial", "confidence"]
      },
      model: "haiku"
    }) as FinancialClassification;

    if (!classification.isFinancial || classification.confidence < 0.7) {
      return {
        executed: false,
        reason: `Not a financial email (confidence: ${classification.confidence})`
      };
    }

    const stateId = 'financial_dashboard';

    // Get current state (or start from an empty state if none exists)
    let state = await context.uiState.get<FinancialDashboardState>(stateId);
    if (!state) {
      state = {
        expenses: [],
        income: [],
        categories: {},
        monthlyTotals: {}
      };
    }

    // Add expense or income
    const item = {
      id: `${classification.type}_${Date.now()}`,
      amount: classification.amount,
      category: classification.category,
      description: classification.description,
      date: classification.date,
      source: email.messageId
    };

    if (classification.type === 'expense') {
      state.expenses.push(item);

      // Update category totals
      if (!state.categories[classification.category]) {
        state.categories[classification.category] = { total: 0, count: 0 };
      }
      state.categories[classification.category].total += classification.amount;
      state.categories[classification.category].count += 1;
    } else if (classification.type === 'income') {
      state.income.push(item);
    }

    // Update monthly totals
    const month = classification.date.substring(0, 7);
    if (!state.monthlyTotals[month]) {
      state.monthlyTotals[month] = { expenses: 0, income: 0, net: 0 };
    }

    if (classification.type === 'expense') {
      state.monthlyTotals[month].expenses += classification.amount;
    } else if (classification.type === 'income') {
      state.monthlyTotals[month].income += classification.amount;
    }

    state.monthlyTotals[month].net =
      state.monthlyTotals[month].income - state.monthlyTotals[month].expenses;

    // Save updated state
    await context.uiState.set(stateId, state);

    // Label the email
    await context.addLabel(email.messageId, 'Finance');
    await context.addLabel(email.messageId, `Finance/${classification.category}`);

    return {
      executed: true,
      reason: `Tracked ${classification.type} of $${classification.amount} in ${classification.category}`,
      actions: [
        `labeled:Finance`,
        `labeled:Finance/${classification.category}`
      ]
    };
  } catch (error) {
    return {
      executed: false,
      reason: `Error: ${(error as Error).message}`
    };
  }
}
```
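
This listener trusts that each email is processed once and that the model returns an ISO date. If either might not hold, two small checks could run before the state is modified. Both helpers and the `TrackedSources` type are hypothetical; the duplicate check relies on the listener storing `email.messageId` in `source`, as it does above.

```typescript
// Hypothetical view of the state: only the `source` fields matter here
interface TrackedSources {
  expenses: Array<{ source: string }>;
  income: Array<{ source: string }>;
}

// Hypothetical check: has this email already been counted?
function alreadyTracked(state: TrackedSources, messageId: string): boolean {
  return (
    state.expenses.some((item) => item.source === messageId) ||
    state.income.some((item) => item.source === messageId)
  );
}

// Hypothetical check: return YYYY-MM when the date starts with YYYY-MM-DD, otherwise null
function toMonthKey(date: string): string | null {
  const match = /^(\d{4})-(0[1-9]|1[0-2])-\d{2}/.exec(date);
  return match ? `${match[1]}-${match[2]}` : null;
}
```

Returning `executed: false` when either check fails prevents double counting and keeps keys such as `March 5` out of `monthlyTotals`.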

---

## 5. WebSocket Protocol Extensions

### 5.1 New Server → Client Messages

```typescript
// UI State instance created/updated (broadcast to all clients)
{
  type: 'ui_state_update',
  stateId: string,
  data: unknown // The full state object
}

// Component instance registered (render in chat)
{
  type: 'component_instance',
  instance: ComponentInstance,
  sessionId: string
}
```
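
Because `ui_state_update` is broadcast to every client, each client has to route it to the components bound to that `stateId`. A minimal client-side sketch, assuming messages arrive as JSON strings; `UIStateStore` and its methods are hypothetical names.

```typescript
// Illustrative name for the 'ui_state_update' message
interface UIStateUpdateMessage {
  type: 'ui_state_update';
  stateId: string;
  data: unknown;
}

// Hypothetical client-side cache with per-state subscriptions
class UIStateStore {
  private snapshots = new Map<string, unknown>();
  private subscribers = new Map<string, Set<() => void>>();

  // Latest known state, or undefined if no update has arrived yet
  getSnapshot(stateId: string): unknown {
    return this.snapshots.get(stateId);
  }

  // Returns an unsubscribe function
  subscribe(stateId: string, onChange: () => void): () => void {
    const callbacks = this.subscribers.get(stateId) ?? new Set<() => void>();
    callbacks.add(onChange);
    this.subscribers.set(stateId, callbacks);
    return () => {
      callbacks.delete(onChange);
    };
  }

  // Assumption: `raw` is the JSON text of one WebSocket message
  handleMessage(raw: string): void {
    const message = JSON.parse(raw) as { type?: string };
    if (message.type !== 'ui_state_update') {
      return;
    }
    // The message carries the full state, so it replaces the snapshot outright
    const { stateId, data } = message as UIStateUpdateMessage;
    this.snapshots.set(stateId, data);
    this.subscribers.get(stateId)?.forEach((callback) => callback());
  }
}
```

The `subscribe`/`getSnapshot` pair fits React's `useSyncExternalStore` hook once `stateId` is bound, which is one way to trigger re-renders.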

### 5.2 New Client → Server Messages

```typescript
// Component triggered action
{
  type: 'component_action',
  instanceId: string,
  actionId: string,
  params: Record<string, unknown>,
  sessionId: string
}
```
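
TypeScript types are erased at runtime, so the server should check the shape of this message before running an action. The sketch below assumes messages arrive as JSON strings; `parseComponentAction` is a hypothetical helper, and returning `null` for invalid input is an assumed policy.

```typescript
// Illustrative name for the 'component_action' message
interface ComponentActionMessage {
  type: 'component_action';
  instanceId: string;
  actionId: string;
  params: Record<string, unknown>;
  sessionId: string;
}

// True for non-null, non-array objects
function isRecord(value: unknown): value is Record<string, unknown> {
  return typeof value === 'object' && value !== null && !Array.isArray(value);
}

// Hypothetical parser: returns null for malformed JSON or a mismatched shape
function parseComponentAction(raw: string): ComponentActionMessage | null {
  let value: unknown;
  try {
    value = JSON.parse(raw);
  } catch {
    return null;
  }
  if (!isRecord(value) || value.type !== 'component_action') {
    return null;
  }

  const { instanceId, actionId, params, sessionId } = value;
  if (
    typeof instanceId !== 'string' ||
    typeof actionId !== 'string' ||
    typeof sessionId !== 'string' ||
    !isRecord(params)
  ) {
    return null;
  }
  return { type: 'component_action', instanceId, actionId, params, sessionId };
}
```

This validates only the envelope; `params` would still need to be checked against the target action's `parameterSchema`.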

### 5.3 HTTP Endpoints

UI state is accessed via HTTP endpoints:

```
GET  /api/ui-state/:stateId - Get UI state by ID
PUT  /api/ui-state/:stateId - Set/update UI state
GET  /api/ui-states - List all UI states
```

---

## 6. Complete Example Use Cases

### 6.1 Financial Dashboard

**UI State**: `financial-dashboard.ts`
```typescript
export const config: UIStateTemplate<FinancialDashboardState> = {
  id: "financial_dashboard",
  name: "Financial Dashboard",
  description: "Tracks income, expenses, and financial metrics",
  initialState: {
    expenses: [],
    income: [],
    categories: {},
    monthlyTotals: {}
  }
};
```

**Components**:
- `spending-chart.tsx` - Line/bar chart of monthly expenses
- `category-breakdown.tsx` - Pie chart of expenses by category
- `transaction-table.tsx` - Sortable table of all transactions

**Actions**:
- `add-expense.ts` - Manually add expense
- `categorize-expense.ts` - Re-categorize existing expense
- `export-financial-data.ts` - Export to CSV

**Listeners**:
- `finance-email-tracker.ts` - Auto-extract from receipts/invoices

### 6.2 Package Tracker

**UI State**: `package-tracker.ts`
```typescript
export const config: UIStateTemplate<PackageTrackerState> = {
  id: "package_tracker",
  name: "Package Tracker",
  description: "Tracks package deliveries",
  initialState: { packages: [] }
};
```

**Components**:
- `package-timeline.tsx` - Visual timeline of package journey
- `delivery-map.tsx` - Map showing package locations
- `package-list.tsx` - List view with filters

**Actions**:
- `mark-delivered.ts` - Mark package as delivered
- `report-package-issue.ts` - Report missing/damaged
- `track-package.ts` - Manually add tracking number

**Listeners**:
- `shipping-notification-listener.ts` - Detect shipping emails, add to tracker
- `delivery-update-listener.ts` - Update status from carrier emails
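
Both listeners above write to the same `packages` array, so they could share one upsert step. The spec does not define `PackageTrackerState`; the fields, status values, and `upsertPackage` helper below are assumptions, as is ignoring carrier emails that arrive out of order.

```typescript
// Hypothetical shape; the spec only defines `packages: []`
interface TrackedPackage {
  trackingNumber: string;
  status: 'shipped' | 'in_transit' | 'delivered';
  updatedAt: string; // ISO 8601 timestamp of the carrier event
}

interface PackageTrackerState {
  packages: TrackedPackage[];
}

// Hypothetical helper: insert a new package or apply a newer status
function upsertPackage(
  state: PackageTrackerState,
  update: TrackedPackage
): PackageTrackerState {
  const existing = state.packages.find((pkg) => pkg.trackingNumber === update.trackingNumber);
  if (!existing) {
    return { packages: [...state.packages, update] };
  }
  // Assumption: an event older than the stored one is stale and is ignored
  if (Date.parse(update.updatedAt) < Date.parse(existing.updatedAt)) {
    return state;
  }
  return { packages: state.packages.map((pkg) => (pkg === existing ? update : pkg)) };
}
```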

### 6.3 Task Board

**UI State**: `task-board.ts`
```typescript
export const config: UIStateTemplate<TaskBoardState> = {
  id: "task_board",
  name: "Task Board",
  description: "Manages tasks and their status",
  initialState: {
    tasks: [],
    columns: { todo: [], in_progress: [], done: [] }
  }
};
```

**Components**:
- `task-kanban.tsx` - Drag-and-drop Kanban board
- `task-priority-matrix.tsx` - Eisenhower matrix
- `task-timeline.tsx` - Gantt-style timeline

**Actions**:
- `create-task.ts` - Create new task
- `update-task-status.ts` - Move task between columns
- `set-task-priority.ts` - Change priority
- `complete-task.ts` - Mark as done

**Listeners**:
- `task-extractor-listener.ts` - Extract tasks from emails with action items
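
The core of `update-task-status.ts` might look like the sketch below. It assumes `columns` holds ordered task IDs and that tasks have `id` and `title` fields; neither is defined in the spec, and `moveTask` is a hypothetical helper.

```typescript
type ColumnId = 'todo' | 'in_progress' | 'done';

// Assumed shape: columns hold task IDs in display order
interface TaskBoardState {
  tasks: Array<{ id: string; title: string }>;
  columns: Record<ColumnId, string[]>;
}

// Hypothetical helper: remove the task from every column, then append it to the target
function moveTask(state: TaskBoardState, taskId: string, target: ColumnId): TaskBoardState {
  if (!state.tasks.some((task) => task.id === taskId)) {
    throw new Error(`Unknown task: ${taskId}`);
  }
  const without = (ids: string[]): string[] => ids.filter((id) => id !== taskId);
  const columns: Record<ColumnId, string[]> = {
    todo: without(state.columns.todo),
    in_progress: without(state.columns.in_progress),
    done: without(state.columns.done)
  };
  columns[target].push(taskId);
  return { ...state, columns };
}
```

Under this shape, `complete-task.ts` is the special case `moveTask(state, taskId, 'done')`.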

### 6.4 Contact Relationship Tracker

**UI State**: `contact-tracker.ts`
```typescript
export const config: UIStateTemplate<ContactTrackerState> = {
  id: "contact_tracker",
  name: "Contact Relationship Tracker",
  description: "Tracks relationships and interactions with contacts",
  initialState: { contacts: {} }
};
```

**Components**:
- `contact-timeline.tsx` - Interaction history timeline
- `contact-heatmap.tsx` - Frequency heatmap
- `contact-network.tsx` - Graph of relationships

**Actions**:
- `add-contact-note.ts` - Add note to contact
- `set-followup-reminder.ts` - Set reminder
- `update-contact-importance.ts` - Change importance level

**Listeners**:
- `contact-tracker-listener.ts` - Update on every email sent/received

### 6.5 Email Analytics Dashboard

**UI State**: `email-analytics.ts`
```typescript
export const config: UIStateTemplate<EmailAnalyticsState> = {
  id: "email_analytics",
  name: "Email Analytics",
  description: "Tracks email volume and response metrics",
  initialState: {
    volumeByDay: {},
    volumeByHour: {},
    volumeBySender: {},
    responseTimeByContact: {},
    avgResponseTime: 0,
    unreadCount: 0,
    totalEmails: 0
  }
};
```

**Components**:
- `email-volume-chart.tsx` - Volume trends
- `response-time-graph.tsx` - Response time analysis
- `sender-breakdown.tsx` - Top senders

**Actions**:
- `filter-analytics.ts` - Filter by date range
- `export-analytics.ts` - Export report

**Listeners**:
- `analytics-tracker-listener.ts` - Update on every email event
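
One way `analytics-tracker-listener.ts` could maintain these fields is sketched below. The value types of the maps, UTC bucketing, minutes as the unit, and both function names are assumptions; the spec gives only the field names and initial values.

```typescript
// Field names come from the template; the map value types are assumptions
interface EmailAnalyticsState {
  volumeByDay: Record<string, number>;
  volumeByHour: Record<string, number>;
  volumeBySender: Record<string, number>;
  responseTimeByContact: Record<string, { totalMinutes: number; count: number }>;
  avgResponseTime: number; // Assumed unit: minutes
  unreadCount: number;
  totalEmails: number;
}

function increment(counts: Record<string, number>, key: string): Record<string, number> {
  return { ...counts, [key]: (counts[key] ?? 0) + 1 };
}

// Hypothetical update for a newly received (unread) email, bucketed in UTC
function recordReceived(
  state: EmailAnalyticsState,
  sender: string,
  receivedAt: Date
): EmailAnalyticsState {
  const iso = receivedAt.toISOString();
  return {
    ...state,
    volumeByDay: increment(state.volumeByDay, iso.slice(0, 10)), // YYYY-MM-DD
    volumeByHour: increment(state.volumeByHour, iso.slice(11, 13)), // HH
    volumeBySender: increment(state.volumeBySender, sender),
    unreadCount: state.unreadCount + 1,
    totalEmails: state.totalEmails + 1
  };
}

// Hypothetical update for a reply; the average is taken over all replies
function recordResponse(
  state: EmailAnalyticsState,
  contact: string,
  minutes: number
): EmailAnalyticsState {
  const previous = state.responseTimeByContact[contact] ?? { totalMinutes: 0, count: 0 };
  const responseTimeByContact = {
    ...state.responseTimeByContact,
    [contact]: { totalMinutes: previous.totalMinutes + minutes, count: previous.count + 1 }
  };
  const all = Object.values(responseTimeByContact);
  const total = all.reduce((sum, entry) => sum + entry.totalMinutes, 0);
  const count = all.reduce((sum, entry) => sum + entry.count, 0);
  return { ...state, responseTimeByContact, avgResponseTime: total / count };
}
```

Storing totals and counts per contact avoids averaging averages: replies of 10 and 20 minutes to one contact and 60 minutes to another give an overall mean of 30, not 37.5.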

### 6.6 Subscription Manager

**UI State**: `subscription-manager.ts`
```typescript
export const config: UIStateTemplate<SubscriptionManagerState> = {
  id: "subscription_manager",
  name: "Subscription Manager",
  description: "Tracks recurring subscriptions and costs",
  initialState: {
    subscriptions: [],
    totalMonthly: 0,
    totalYearly: 0
  }
};
```

**Components**:
- `subscription-timeline.tsx` - Billing timeline
- `subscription-cost-breakdown.tsx` - Cost by category
- `subscription-list.tsx` - Sortable list

**Actions**:
- `unsubscribe.ts` - Mark as cancelled
- `update-subscription-cost.ts` - Update cost
- `add-subscription.ts` - Manually add

**Listeners**:
- `billing-email-listener.ts` - Detect billing emails
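
`totalMonthly` and `totalYearly` are derived values, so every action that changes `subscriptions` could recompute them rather than adjust them incrementally. In this sketch the `Subscription` fields, the two billing cycles, and `withTotals` are assumptions.

```typescript
// Hypothetical shape; the spec only defines `subscriptions: []`
interface Subscription {
  name: string;
  cost: number; // Charged once per billing cycle
  cycle: 'monthly' | 'yearly';
  cancelled: boolean;
}

interface SubscriptionManagerState {
  subscriptions: Subscription[];
  totalMonthly: number;
  totalYearly: number;
}

// Hypothetical helper: rebuild the state with totals derived from active subscriptions
function withTotals(subscriptions: Subscription[]): SubscriptionManagerState {
  const yearly = subscriptions
    .filter((sub) => !sub.cancelled)
    .reduce((sum, sub) => sum + (sub.cycle === 'monthly' ? sub.cost * 12 : sub.cost), 0);
  const roundToCents = (amount: number): number => Math.round(amount * 100) / 100;

  return {
    subscriptions,
    totalMonthly: roundToCents(yearly / 12), // Yearly plans are spread over 12 months
    totalYearly: roundToCents(yearly)
  };
}
```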

### 6.7 Event/Meeting Calendar

**UI State**: `meeting-calendar.ts`
```typescript
export const config: UIStateTemplate<MeetingCalendarState> = {
  id: "meeting_calendar",
  name: "Meeting Calendar",
  description: "Tracks events and meetings",
  initialState: { events: [] }
};
```

**Components**:
- `calendar-week-view.tsx` - Week calendar
- `upcoming-events-list.tsx` - List of upcoming events
- `event-timeline.tsx` - Timeline view

**Actions**:
- `accept-meeting.ts` - Accept invite
- `decline-meeting.ts` - Decline invite
- `propose-new-time.ts` - Suggest alternative

**Listeners**:
- `calendar-invite-listener.ts` - Parse calendar invites

### 6.8 Email Thread Visualizer

**UI State**: `thread-visualizer.ts`
```typescript
export const config: UIStateTemplate<ThreadVisualizerState> = {
  id: "thread_visualizer",
  name: "Email Thread Visualizer",
  description: "Visualizes email thread relationships",
  initialState: { threads: [] }
};
```

**Components**:
- `thread-graph.tsx` - D3 graph visualization
- `participant-network.tsx` - Network of participants

**Actions**:
- `archive-thread.ts` - Archive entire thread
- `mute-thread.ts` - Mute conversation

**Listeners**:
- `thread-builder-listener.ts` - Build thread relationships

---

## 7. Implementation Checklist

### Phase 1: Core Infrastructure
- [ ] Implement UIStateManager class with get/set operations
- [ ] Create UIStateTemplate type definitions
- [ ] Add file-based discovery for ui-states/
- [ ] Implement hot reload for UI state templates
- [ ] Add HTTP endpoints for UI state (GET/PUT)
- [ ] Add UI state operations to ActionContext
- [ ] Add UI state operations to ListenerContext

### Phase 2: Component System
- [ ] Implement ComponentManager class
- [ ] Create ComponentTemplate type definitions
- [ ] Add file-based discovery for components/
- [ ] Create ComponentContext for backend operations

### Phase 3: WebSocket Integration
- [ ] Add UI state templates broadcast on connect
- [ ] Add UI state update messages
- [ ] Add component templates broadcast
- [ ] Add component instance messages
- [ ] Add component lifecycle handlers
- [ ] Add component action handlers

### Phase 4: Frontend
- [ ] Create custom component loader
- [ ] Add UI state subscription system
- [ ] Implement component renderer in chat
- [ ] Add interactive component actions
- [ ] Create component panel system

### Phase 5: Examples
- [ ] Implement financial dashboard example
- [ ] Implement package tracker example
- [ ] Implement task board example
- [ ] Create documentation and tutorials

---

## 8. Type Definitions Summary

```typescript
// UI State
interface UIStateTemplate<T = unknown> {
  id: string;
  name: string;
  description?: string;
  initialState: T;
}

// Components
interface ComponentTemplate {
  id: string;
  name: string;
  description?: string;
  stateId: string; // Which UI state this component uses
}

interface ComponentInstance {
  instanceId: string;
  componentId: string;
  stateId: string;
}

interface ComponentProps<T = unknown> {
  state: T;
  onAction: (actionId: string, params: Record<string, unknown>) => void;
}

interface ComponentContext {
  uiState: {
    get<T>(stateId: string): Promise<T | null>;
    set<T>(stateId: string, data: T): Promise<void>;
  };
  triggerAction: (templateId: string, params: Record<string, unknown>) => Promise<ActionResult>;
  notify: (message: string, type?: 'info' | 'success' | 'warning' | 'error') => void;
  log: (message: string, data?: Record<string, unknown>) => void;
}

// Updates to existing types
interface ActionContext {
  // Existing properties...
  emailAPI: EmailAPI;
  callAgent: (options: AgentOptions) => Promise<StructuredOutput>;
  notify: (message: string) => void;
  log: (message: string, data?: Record<string, unknown>) => void;
  sendEmail: (params: SendEmailParams) => Promise<void>;
  addUserMessage: (content: string) => void;
  addAssistantMessage: (content: string) => void;

  // NEW
  uiState: {
    get<T>(stateId: string): Promise<T | null>;
    set<T>(stateId: string, data: T): Promise<void>;
  };
}

interface ListenerContext {
  // Existing properties...
  archiveEmail: (emailId: string) => Promise<void>;
  starEmail: (emailId: string) => Promise<void>;
  unstarEmail: (emailId: string) => Promise<void>;
  markAsRead: (emailId: string) => Promise<void>;
  markAsUnread: (emailId: string) => Promise<void>;
  addLabel: (emailId: string, label: string) => Promise<void>;
  removeLabel: (emailId: string, label: string) => Promise<void>;
  callAgent: (options: AgentOptions) => Promise<StructuredOutput>;
  notify: (message: string) => void;

  // NEW
  uiState: {
    get<T>(stateId: string): Promise<T | null>;
    set<T>(stateId: string, data: T): Promise<void>;
  };
}

interface ActionResult {
  success: boolean;
  message: string;
  data?: Record<string, unknown>;
  components?: ComponentInstance[]; // NEW
  suggestedActions?: ActionInstance[];
  refreshInbox?: boolean;
}

interface ListenerResult {
  executed: boolean;
  reason: string;
  actions?: string[];
  components?: ComponentInstance[]; // NEW
}
```

---

## 9. Benefits of This Architecture

1. **Separation of Concerns**: State management is independent of presentation
2. **Reusability**: The same state can power multiple visualizations
3. **Real-time**: Changes propagate immediately to all connected clients
4. **Persistence**: State survives across sessions
5. **Composability**: Actions, listeners, and components work together seamlessly
6. **Extensibility**: Users can add new state types and components easily
7. **Type Safety**: Full TypeScript support throughout
8. **Auditability**: All state changes are logged
9. **Flexibility**: Components can be inline, panel, or modal
10. **Interactivity**: Components can trigger actions with parameters

---

## 10. Migration Path

For existing implementations:

1. **Backward Compatible**: Existing actions and listeners continue to work
2. **Opt-in**: UI state is used only when an action, listener, or component explicitly accesses it
3. **Gradual Adoption**: Features can be migrated one at a time
4. **No Breaking Changes**: All new features are additive

---

## Conclusion

This specification defines how the email agent stores persistent UI state and renders custom components. Actions and listeners gain a `uiState` API and an optional `components` result field, so interactive, data-driven views can be added without changing existing scripts.
