# UI State and Components System

## Overview

The UI State and Components System lets you build persistent, interactive UI components that display and manipulate structured data in the email agent. It separates **state management** (data) from **rendering** (presentation): actions and listeners update state, and components visualize it.

## Architecture

```
┌──────────────────────────────────────────────────────┐
│                   Frontend (React)                   │
│  ┌──────────────┐  ┌──────────────┐                  │
│  │  Component   │  │  Component   │                  │
│  │  Renderer    │  │  Registry    │                  │
│  └──────┬───────┘  └──────┬───────┘                  │
│         └─────────────────┤                          │
└───────────────────────────┼──────────────────────────┘
                            │ WebSocket
┌───────────────────────────┼──────────────────────────┐
│  Backend                  │                          │
│  ┌────────────────────────▼───────────────────────┐  │
│  │                WebSocketHandler                │  │
│  │    (Broadcasts state updates & components)     │  │
│  └─────────────────┬──────────────────────────────┘  │
│                    │                                 │
│  ┌─────────────────▼──────┐  ┌────────────────────┐  │
│  │   UIStateManager       │  │  ComponentManager  │  │
│  │  (Template discovery,  │  │  (Instance mgmt)   │  │
│  │   Hot reload, DB ops)  │  │                    │  │
│  └─────────────────┬──────┘  └────────────────────┘  │
│                    │                                 │
│  ┌─────────────────▼──────────────────────────────┐  │
│  │                DatabaseManager                 │  │
│  │         (Persistent storage in SQLite)         │  │
│  └────────────────────────────────────────────────┘  │
└──────────────────────────────────────────────────────┘
```
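
The write path through these layers can be sketched in a few lines: persist the state and notify clients. This is a minimal sketch, not the real `UIStateManager`. `createStateManager` and `broadcast` are hypothetical names, and a `Map` stands in for SQLite.

```typescript
// Same fields as the ui_state_update WebSocket message
interface UIStateUpdate {
  type: 'ui_state_update';
  stateId: string;
  data: unknown;
}

// Hypothetical stand-in for UIStateManager; `broadcast` plays the WebSocketHandler role
function createStateManager(broadcast: (message: UIStateUpdate) => void) {
  // Stand-in for the database: state ID -> serialized JSON
  const rows = new Map<string, string>();

  return {
    get<T>(stateId: string): T | null {
      const row = rows.get(stateId);
      return row === undefined ? null : (JSON.parse(row) as T);
    },
    set<T>(stateId: string, data: T): void {
      // Persist the state and notify connected clients
      rows.set(stateId, JSON.stringify(data));
      broadcast({ type: 'ui_state_update', stateId, data });
    }
  };
}

// Collect broadcasts in an array instead of sending them over a socket
const received: UIStateUpdate[] = [];
const manager = createStateManager(message => received.push(message));
manager.set('my_state', { items: [], count: 0 });
```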

## Quick Start

### 1. Create a UI State Template

Define your data structure in `agent/custom_scripts/ui-states/`:

```typescript
// agent/custom_scripts/ui-states/my-state.ts
import type { UIStateTemplate } from '../types';

// Exported so actions can import the type
export interface MyState {
  items: Array<{ id: string; name: string }>;
  count: number;
}

export const config: UIStateTemplate<MyState> = {
  id: 'my_state',
  name: 'My State',
  description: 'Description of what this state represents',
  initialState: {
    items: [],
    count: 0
  }
};
```
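
If you seed new state from `initialState`, copy it first so later changes cannot leak back into the template. A minimal sketch, assuming JSON-serializable state; `freshState` is a hypothetical helper, and the `UIStateTemplate` shape is inferred from the fields used in this step rather than copied from `types`.

```typescript
// Assumed shape, inferred from the template fields used in my-state.ts
interface UIStateTemplate<T> {
  id: string;
  name: string;
  description: string;
  initialState: T;
}

// Hypothetical helper: deep-copies the defaults via a JSON round trip
function freshState<T>(template: UIStateTemplate<T>): T {
  return JSON.parse(JSON.stringify(template.initialState)) as T;
}

const template: UIStateTemplate<{ items: string[]; count: number }> = {
  id: 'my_state',
  name: 'My State',
  description: 'Description of what this state represents',
  initialState: { items: [], count: 0 }
};

// Changing the copy leaves template.initialState untouched
const seeded = freshState(template);
seeded.items.push('first');
```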

### 2. Create a React Component

Create a component in `client/components/custom/`:

```typescript
// client/components/custom/MyComponent.tsx
import React from 'react';
import type { ComponentProps } from './ComponentRegistry';

interface MyState {
  items: Array<{ id: string; name: string }>;
  count: number;
}

export const MyComponent: React.FC<ComponentProps<MyState>> = ({ state, onAction }) => {
  return (
    <div className="bg-white rounded-lg border p-4">
      <h2 className="text-lg font-bold mb-2">My Component</h2>
      <div>Count: {state.count}</div>
      <div>
        {state.items.map(item => (
          <div key={item.id}>{item.name}</div>
        ))}
      </div>
    </div>
  );
};
```
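
`MyComponent` receives `onAction` but does not call it yet. One way to make it interactive is to keep the event logic in a plain function, as in this sketch. `createAddItemHandler` is a hypothetical name; the action ID and `name` parameter match the `update_my_state` action from step 4.

```typescript
// Same signature as the onAction prop
type OnAction = (actionId: string, params: Record<string, any>) => void;

// Hypothetical helper: returns a handler that triggers the action for non-empty names
function createAddItemHandler(onAction: OnAction) {
  return (rawName: string): boolean => {
    const itemName = rawName.trim();
    if (itemName === '') {
      return false; // Skip blank input instead of sending an empty name
    }
    onAction('update_my_state', { name: itemName });
    return true;
  };
}
```

Inside the component, `const addItem = createAddItemHandler(onAction)` can then back a button such as `<button onClick={() => addItem('New item')}>Add</button>`.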

### 3. Register the Component

Add the component to `ComponentRegistry.ts`, keyed by the component ID that actions will reference:

```typescript
// client/components/custom/ComponentRegistry.ts
import { MyComponent } from './MyComponent';

const componentRegistry = {
  'my_component': MyComponent,
  'task_board': TaskBoard,
  // ... other components
};
```
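
The registry is a plain map from component ID to component, so rendering an instance comes down to a key lookup. A minimal sketch of that lookup; `resolveComponent` is hypothetical, and strings stand in for React components to keep it self-contained.

```typescript
// Hypothetical lookup: returns null for IDs that were never registered
function resolveComponent<C>(registry: Record<string, C>, componentId: string): C | null {
  // Check own keys only, so inherited names like "toString" do not match
  return Object.prototype.hasOwnProperty.call(registry, componentId)
    ? registry[componentId]
    : null;
}

// Strings stand in for the MyComponent and TaskBoard React components
const registry: Record<string, string> = {
  'my_component': 'MyComponent',
  'task_board': 'TaskBoard'
};
```

Returning `null` lets a renderer show a fallback for an unknown ID instead of crashing.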

### 4. Create an Action to Update State

Define the action in `agent/custom_scripts/actions/`:

```typescript
// agent/custom_scripts/actions/update-my-state.ts
import type { ActionTemplate, ActionContext, ActionResult } from '../types';
import type { MyState } from '../ui-states/my-state';

export const config: ActionTemplate = {
  id: 'update_my_state',
  name: 'Update My State',
  description: 'Update the state and show component',
  icon: '📝',
  parameterSchema: {
    type: 'object',
    properties: {
      name: { type: 'string', description: 'Item name' }
    },
    required: ['name']
  }
};

export async function handler(
  params: { name: string },
  context: ActionContext
): Promise<ActionResult> {
  const stateId = 'my_state';

  // Get current state
  let state = await context.uiState.get<MyState>(stateId);

  if (!state) {
    state = { items: [], count: 0 };
  }

  // Update state
  state.items.push({
    id: `item_${Date.now()}`,
    name: params.name
  });
  state.count++;

  // Save state
  await context.uiState.set(stateId, state);

  // Return component to render
  return {
    success: true,
    message: `Added "${params.name}"`,
    components: [{
      instanceId: `comp_${Date.now()}`,
      componentId: 'my_component',
      stateId
    }]
  };
}
```
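
`parameterSchema` declares which parameters an action expects. This sketch shows what checking incoming `params` against it could look like; `findParamErrors` is hypothetical, it covers only primitive property types, and it does not imply the runtime validates parameters this way.

```typescript
// Assumed subset of the schema: primitive property types only
interface ParameterSchema {
  type: 'object';
  properties: Record<string, { type: 'string' | 'number' | 'boolean'; description?: string }>;
  required?: string[];
}

// Hypothetical check: returns one message per problem, or an empty array
function findParamErrors(schema: ParameterSchema, params: Record<string, unknown>): string[] {
  const errors: string[] = [];

  // Every required key must be present
  for (const key of schema.required ?? []) {
    if (params[key] === undefined) {
      errors.push(`missing required parameter: ${key}`);
    }
  }

  // Every supplied value must match its declared type
  for (const [key, spec] of Object.entries(schema.properties)) {
    const value = params[key];
    if (value !== undefined && typeof value !== spec.type) {
      errors.push(`${key} must be a ${spec.type}`);
    }
  }

  return errors;
}

// The schema from update_my_state
const schema: ParameterSchema = {
  type: 'object',
  properties: { name: { type: 'string', description: 'Item name' } },
  required: ['name']
};
```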

## Example: Task Board

A complete Task Board implementation is included:

- **State**: `agent/custom_scripts/ui-states/task-board.ts`
- **Component**: `client/components/custom/TaskBoard.tsx`
- **Actions**:
  - `create-task.ts` - Create new tasks
  - `update-task-status.ts` - Move tasks between columns

### Usage

1. **Create a task manually**:
   ```
   Ask the agent: "Create a task to review the quarterly report, high priority, due next Friday"
   ```

2. **Tasks appear automatically from emails**:
   - The system can extract action items from emails
   - Tasks link back to source emails
   - Tasks are organized in Kanban columns (To Do, In Progress, Done)

## API Reference

### UI State Operations (Backend)

#### From an Action or Listener Context

```typescript
// Get UI state
const state = await context.uiState.get<MyState>(stateId);

// Set/update UI state
await context.uiState.set(stateId, newState);
```
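
Most updates combine these two calls into a read, transform, write sequence. A minimal sketch of a wrapper for that pattern; `updateUIState` is hypothetical, and the `UIStateAccess` interface assumes `get` resolves to `null` when no state exists yet.

```typescript
// Assumed shape of context.uiState
interface UIStateAccess {
  get<T>(stateId: string): Promise<T | null>;
  set<T>(stateId: string, data: T): Promise<void>;
}

// Hypothetical helper: read (or fall back), transform, write, and return the new state
async function updateUIState<T>(
  uiState: UIStateAccess,
  stateId: string,
  fallback: T,
  update: (current: T) => T
): Promise<T> {
  const current = (await uiState.get<T>(stateId)) ?? fallback;
  const next = update(current);
  await uiState.set(stateId, next);
  return next;
}
```

The read and the write are separate calls, so two handlers updating the same `stateId` at the same time can overwrite each other's changes.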

### Component Props (Frontend)

```typescript
interface ComponentProps<T> {
  state: T;                    // Current UI state data
  onAction: (                  // Trigger action from component
    actionId: string,
    params: Record<string, any>
  ) => void;
}
```

### HTTP Endpoints

- `GET /api/ui-state/:stateId` - Fetch UI state
- `PUT /api/ui-state/:stateId` - Update UI state
- `DELETE /api/ui-state/:stateId` - Delete UI state
- `GET /api/ui-states` - List all UI states
- `GET /api/ui-state-templates` - List templates
- `GET /api/component-templates` - List component templates

### WebSocket Messages

**Server → Client:**
```typescript
// State updated
{
  type: 'ui_state_update',
  stateId: string,
  data: any
}

// Component instance to render
{
  type: 'component_instance',
  instance: ComponentInstance,
  sessionId: string
}

// Initial templates on connect
{
  type: 'ui_state_templates',
  templates: UIStateTemplate[]
}

{
  type: 'component_templates',
  templates: ComponentTemplate[]
}
```
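
Because every message carries a `type` field, a client can treat them as a discriminated union and fold them into local state. A minimal sketch: `ClientStore` and `applyMessage` are hypothetical, the instance fields are taken from the `components` entry an action returns, and template contents are left as `unknown`.

```typescript
// Assumed instance shape, matching the components entry returned by actions
interface RenderedInstance {
  instanceId: string;
  componentId: string;
  stateId: string;
}

type ServerMessage =
  | { type: 'ui_state_update'; stateId: string; data: unknown }
  | { type: 'component_instance'; instance: RenderedInstance; sessionId: string }
  | { type: 'ui_state_templates'; templates: unknown[] }
  | { type: 'component_templates'; templates: unknown[] };

// Hypothetical client-side store
interface ClientStore {
  states: Record<string, unknown>;
  instances: RenderedInstance[];
  stateTemplates: unknown[];
  componentTemplates: unknown[];
}

// Returns a new store for each message, so it can be used as a reducer
function applyMessage(store: ClientStore, message: ServerMessage): ClientStore {
  switch (message.type) {
    case 'ui_state_update':
      return { ...store, states: { ...store.states, [message.stateId]: message.data } };
    case 'component_instance':
      return { ...store, instances: [...store.instances, message.instance] };
    case 'ui_state_templates':
      return { ...store, stateTemplates: message.templates };
    case 'component_templates':
      return { ...store, componentTemplates: message.templates };
  }
}
```

Keying state by `stateId` rather than by instance means every component bound to the same state picks up a single update.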

**Client → Server:**
```typescript
// Trigger action from component
{
  type: 'component_action',
  instanceId: string,
  actionId: string,
  params: Record<string, any>
}
```
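
The `onAction` prop takes only `actionId` and `params`, while this message also needs an `instanceId`. One way to bridge the two is to bind the instance ID when the component is rendered. In this sketch, `bindOnAction` is hypothetical.

```typescript
// Hypothetical helper: builds the onAction prop for one component instance
function bindOnAction(instanceId: string, send: (message: Record<string, any>) => void) {
  return (actionId: string, params: Record<string, any>): void => {
    send({ type: 'component_action', instanceId, actionId, params });
  };
}
```

With the `sendMessage` function from `useWebSocket()`, a renderer could pass `bindOnAction(instance.instanceId, sendMessage)` as `onAction`.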

## File Structure

```
agent/custom_scripts/
├── ui-states/           # UI state templates
│   └── task-board.ts
├── components/          # Component metadata (not React code)
│   └── (future: component configs)
├── actions/             # Actions that update UI state
│   ├── create-task.ts
│   └── update-task-status.ts
├── listeners/           # Listeners that update UI state
│   └── task-extractor-listener.ts
└── .logs/
    └── ui-states/       # State update logs

client/components/custom/
├── ComponentRegistry.ts  # Component registration
├── TaskBoard.tsx         # React components
└── ...

ccsdk/
├── ui-state-manager.ts   # Backend state management
├── component-manager.ts  # Backend component management
└── ...
```

## Features

- ✅ **Persistent State** - Data survives across sessions
- ✅ **Real-time Updates** - Changes propagate via WebSocket
- ✅ **Type Safe** - Full TypeScript support with generics
- ✅ **Hot Reload** - Templates reload automatically on file changes
- ✅ **Audit Trail** - All state changes logged to JSONL
- ✅ **Interactive Components** - Trigger actions from UI
- ✅ **Separation of Concerns** - State independent of presentation

## Best Practices

1. **Keep state flat** - Avoid deeply nested structures
2. **Use immutable updates** - Always replace entire state objects
3. **Add TypeScript interfaces** - Define strong types for your state
4. **Component naming** - Use descriptive, unique component IDs
5. **Error handling** - Always wrap state operations in `try`/`catch`
6. **Logging** - Use `context.log()` for debugging
7. **Initial state** - Always provide sensible defaults
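
The error handling and logging practices can be combined in one wrapper, sketched below. `runStateOperation` is hypothetical, `context.log()` is assumed to accept a single string, and the result type keeps only the `success` and `message` fields of an action result.

```typescript
// Assumed subsets of ActionContext and ActionResult
interface LoggingContext {
  log(message: string): void;
}
interface SimpleResult {
  success: boolean;
  message: string;
}

// Hypothetical wrapper: logs the outcome and turns thrown errors into a failed result
async function runStateOperation(
  context: LoggingContext,
  label: string,
  operation: () => Promise<string>
): Promise<SimpleResult> {
  try {
    const message = await operation();
    context.log(`${label}: ok`);
    return { success: true, message };
  } catch (error) {
    // Anything can be thrown, so normalize it to a string
    const reason = error instanceof Error ? error.message : String(error);
    context.log(`${label}: failed (${reason})`);
    return { success: false, message: reason };
  }
}
```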

## Troubleshooting

### Component not rendering

- Confirm the component is registered in `ComponentRegistry.ts`
- Check the browser console for errors
- Verify that the `componentId` returned by the action matches the registry key
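
The ID check can be scripted. A minimal sketch, where `findUnregistered` is a hypothetical helper that takes the `components` array from an action result and the registry object:

```typescript
// Hypothetical check: lists component IDs that have no registry entry
function findUnregistered(
  components: Array<{ componentId: string }>,
  registry: Record<string, unknown>
): string[] {
  const registered = new Set(Object.keys(registry));
  return components.map(c => c.componentId).filter(id => !registered.has(id));
}
```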

### State not persisting

- Confirm the database has a `ui_states` table (run the migration if needed)
- Verify that the same state ID is used across `get` and `set` calls
- Check `.logs/ui-states/` for state update logs

### WebSocket not updating

- Ensure the WebSocket connection is open
- Check the browser console for WebSocket errors
- Verify that `UIStateManager` is initialized in `server.ts`
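
The connection status is exposed through the standard `WebSocket.readyState` property. A small sketch for logging it in readable form; `describeSocket` is a hypothetical helper.

```typescript
// Standard readyState values 0 through 3, in order
const READY_STATES = ['CONNECTING', 'OPEN', 'CLOSING', 'CLOSED'];

// Hypothetical helper: accepts any object with a readyState, including a WebSocket
function describeSocket(socket: { readyState: number }): string {
  return READY_STATES[socket.readyState] ?? 'UNKNOWN';
}
```

If the socket reports `CONNECTING` or `CLOSED`, state updates are not reaching the client.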

## Next Steps

- Explore the Task Board example
- Create your own UI state and component
- Add listeners to automatically update state from emails
- Build interactive dashboards for your email workflows

For detailed implementation, see `UI_STATE_COMPONENTS_SPEC.md`.
