# Recursive Code Generation - Email Agent Listeners

## Twitter Thread Content

### Tweet 2: How Listeners Work

Listeners are TypeScript files that respond to email events. The magic? They can spawn Claude subagents on demand using `context.callAgent()`.

This creates a recursive pattern: your code calls AI, and the AI returns structured output that drives your code's next decision.

```mermaid
sequenceDiagram
    participant Email as 📧 New Email
    participant LM as ListenersManager
    participant Listener as 💻 Your Listener Code
    participant Agent as 🤖 Claude Subagent
    participant Actions as ⚡ Email Actions

    Email->>LM: email_received event
    LM->>LM: Find matching listeners
    LM->>Listener: handler(email, context)

    Note over Listener: Your TypeScript code runs

    Listener->>Agent: context.callAgent({<br/>  prompt: "Is this a finance email?",<br/>  schema: { category, confidence }  <br/>})

    Note over Agent: AI analyzes email content

    Agent-->>Listener: { category: "finance", confidence: 0.95 }

    Note over Listener: Decision logic based on AI output

    Listener->>Actions: context.addLabel("Finance")
    Listener->>Actions: context.starEmail()

    Listener-->>LM: Return result
    LM->>LM: Log execution
```
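
The `ListenersManager` side of this sequence (find matching listeners, call each handler, log the execution) could look roughly like the minimal sketch below. The `dispatch` function, the `RegisteredListener` and `ExecutionLog` shapes, and the sequential, catch-and-continue error handling are all assumptions for illustration, not the actual implementation.

```typescript
// Trimmed-down stand-ins for the real Email and ListenerContext types.
interface Email {
  messageId: string;
  subject: string;
}
interface ListenerContext {
  addLabel(emailId: string, label: string): Promise<void>;
}

// Hypothetical shapes: the real manager may track different fields.
interface RegisteredListener {
  id: string;
  event: string;
  handler(email: Email, context: ListenerContext): Promise<unknown>;
}
interface ExecutionLog {
  listenerId: string;
  durationMs: number;
  result?: unknown;
  error?: string;
}

// Hypothetical helper: runs every listener subscribed to `eventName`, in order.
async function dispatch(
  eventName: string,
  email: Email,
  listeners: RegisteredListener[],
  context: ListenerContext,
): Promise<ExecutionLog[]> {
  const logs: ExecutionLog[] = [];
  for (const listener of listeners.filter((l) => l.event === eventName)) {
    const start = Date.now();
    try {
      const result = await listener.handler(email, context);
      logs.push({ listenerId: listener.id, durationMs: Date.now() - start, result });
    } catch (err) {
      // Record the failure and move on to the next listener.
      logs.push({ listenerId: listener.id, durationMs: Date.now() - start, error: String(err) });
    }
  }
  return logs;
}
```

Catching errors per listener means one broken script cannot stop the others from handling the same email.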

## The Recursive Pattern

**Why "recursive"?**

1. **You write code** - Create a listener in TypeScript
2. **Code spawns AI** - Your listener calls `context.callAgent()`
3. **AI returns structured data** - Your listener receives a schema-validated response
4. **Code uses AI output** - Your listener branches on the AI's analysis
5. **Repeat as needed** - Any listener can spawn multiple agents

This creates flexible automation where:
- Complex logic stays in your code (control flow, email operations)
- Nuanced decisions are delegated to AI (categorization, sentiment, extraction)
- AI responses are schema-validated, and every execution is logged
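
To make the "repeat as needed" step concrete, here is a minimal sketch in which the first agent's answer decides whether a second agent runs at all. The `findInvoiceAmount` function, the prompts, and the `category`/`amount` fields are hypothetical, and `AgentContext` is a cut-down stand-in for `ListenerContext`.

```typescript
// Cut-down stand-in for ListenerContext; only callAgent() is needed here.
interface AgentContext {
  callAgent<T>(options: { prompt: string; schema: object }): Promise<T>;
}

// Hypothetical helper: classify first, extract only when the email is an invoice.
async function findInvoiceAmount(body: string, context: AgentContext): Promise<number | null> {
  // First agent: categorize the email.
  const { category } = await context.callAgent<{ category: string }>({
    prompt: `Categorize this email:\n${body}`,
    schema: {
      type: "object",
      properties: { category: { type: "string", enum: ["invoice", "other"] } },
      required: ["category"],
    },
  });

  // Plain control flow decides whether a second agent is needed.
  if (category !== "invoice") return null;

  // Second agent: extract the amount.
  const { amount } = await context.callAgent<{ amount: number }>({
    prompt: `Extract the total amount due from this invoice:\n${body}`,
    schema: {
      type: "object",
      properties: { amount: { type: "number" } },
      required: ["amount"],
    },
  });
  return amount;
}
```

Emails that are not invoices cost one agent call instead of two, and each prompt stays focused on a single question.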

## Real Example: Finance Email Labeler

```typescript
// agent/custom_scripts/listeners/finance-email-labeler.ts
export async function handler(email: Email, context: ListenerContext) {
  // Option 1: Simple heuristics (current implementation)
  const hasFinanceKeywords = checkKeywords(email);
  if (hasFinanceKeywords) {
    await context.addLabel(email.messageId, "Finance");
  }

  // Option 2: AI-powered (when callAgent is implemented)
  const analysis = await context.callAgent({
    prompt: `Analyze this email and determine if it's finance-related:
             From: ${email.from}
             Subject: ${email.subject}
             Body: ${email.body}`,
    schema: {
      type: "object",
      properties: {
        isFinance: { type: "boolean" },
        category: { type: "string", enum: ["invoice", "payment", "statement"] },
        confidence: { type: "number" }
      }
    }
  });

  if (analysis.isFinance && analysis.confidence > 0.8) {
    await context.addLabel(email.messageId, "Finance");
    await context.addLabel(email.messageId, analysis.category);
  }
}
```

## Key Benefits

1. **Flexible**: Change behavior without modifying the core system
2. **Powerful**: Full access to email operations + AI reasoning
3. **Type-safe**: Schema validation ensures correct AI outputs
4. **Auditable**: All executions logged with timing and results
5. **Hot-reload**: Listeners reload on file changes during development
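
To show what the type-safety benefit covers, here is a minimal sketch of a validator for a small subset of JSON Schema (flat objects with `required`, primitive `type`, and string `enum`). The `schemaErrors` helper is hypothetical and is not how `callAgent()` necessarily validates; a real setup would more likely rely on a full JSON Schema validator.

```typescript
// Assumed subset of JSON Schema: flat objects with primitive fields only.
interface FieldSchema {
  type: "string" | "number" | "boolean";
  enum?: string[];
}
interface ObjectSchema {
  type: "object";
  properties: Record<string, FieldSchema>;
  required?: string[];
}

// Hypothetical helper: returns a list of problems, empty when the value conforms.
function schemaErrors(value: unknown, schema: ObjectSchema): string[] {
  if (typeof value !== "object" || value === null || Array.isArray(value)) {
    return ["expected an object"];
  }
  const obj = value as Record<string, unknown>;
  const errors: string[] = [];
  for (const key of schema.required ?? []) {
    if (!(key in obj)) errors.push(`missing ${key}`);
  }
  for (const [key, field] of Object.entries(schema.properties)) {
    if (!(key in obj)) continue; // absent fields were handled by the required check
    if (typeof obj[key] !== field.type) {
      errors.push(`${key}: expected ${field.type}`);
    } else if (field.enum && !field.enum.includes(obj[key] as string)) {
      errors.push(`${key}: not in enum`);
    }
  }
  return errors;
}

const financeSchema: ObjectSchema = {
  type: "object",
  properties: {
    isFinance: { type: "boolean" },
    category: { type: "string", enum: ["invoice", "payment", "statement"] },
    confidence: { type: "number" },
  },
  required: ["isFinance", "confidence"],
};

console.log(schemaErrors({ isFinance: true, category: "invoice", confidence: 0.95 }, financeSchema));
console.log(schemaErrors({ isFinance: "yes", category: "refund" }, financeSchema));
```

The first response passes with no errors; the second is rejected for a missing field, a wrong type, and an out-of-enum value. A well-formed but mistaken classification would still pass, which is where a confidence threshold helps.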

## Architecture Overview

```mermaid
graph TB
    subgraph "Your Code Layer"
        L1[Listener 1:<br/>Finance Labeler]
        L2[Listener 2:<br/>Newsletter Archiver]
        L3[Listener 3:<br/>Priority Detector]
    end

    subgraph "SDK Layer"
        LM[ListenersManager]
        CTX[ListenerContext]
    end

    subgraph "AI Layer"
        AGENT[Claude Subagents<br/>🤖]
    end

    subgraph "Email Layer"
        IMAP[IMAP Manager]
        DB[(Database)]
    end

    EMAIL[📧 New Email] --> LM
    LM --> L1
    LM --> L2
    LM --> L3

    L1 --> CTX
    L2 --> CTX
    L3 --> CTX

    CTX -->|"callAgent()"| AGENT
    CTX -->|"addLabel(), archive(), etc"| IMAP
    CTX -->|"updateEmailFlags()"| DB

    AGENT -.->|Structured Output| CTX

    style L1 fill:#e1f5ff
    style L2 fill:#e1f5ff
    style L3 fill:#e1f5ff
    style AGENT fill:#fff5e1
    style CTX fill:#f0e1ff
```

## Context Methods Available to Listeners

```typescript
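// Supporting types, matching the shapes in LISTENERS_SPEC.md
type JSONSchema = { type: "object"; properties: Record<string, any>; required?: string[] }
type NotifyOptions = { priority?: "low" | "normal" | "high" }

interface ListenerContext {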
  // Email operations
  archiveEmail(emailId: string): Promise<void>
  starEmail(emailId: string): Promise<void>
  unstarEmail(emailId: string): Promise<void>
  markAsRead(emailId: string): Promise<void>
  markAsUnread(emailId: string): Promise<void>
  addLabel(emailId: string, label: string): Promise<void>
  removeLabel(emailId: string, label: string): Promise<void>

  // AI spawning (the recursive part!)
  callAgent<T>(options: {
    prompt: string
    schema: JSONSchema
    model?: "opus" | "sonnet" | "haiku"
  }): Promise<T>

  // Notifications
  notify(message: string, options?: NotifyOptions): Promise<void>
}
```
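
As an example of these methods working together, here is a minimal sketch of the Newsletter Archiver from the architecture diagram. The method signatures mirror the interface above, while the `archiveNewsletter` function, the prompt, the `isNewsletter` field, the label name, and the choice of `"haiku"` are assumptions.

```typescript
interface Email {
  messageId: string;
  from: string;
  subject: string;
}

// The subset of ListenerContext that this listener uses.
interface ArchiverContext {
  addLabel(emailId: string, label: string): Promise<void>;
  markAsRead(emailId: string): Promise<void>;
  archiveEmail(emailId: string): Promise<void>;
  callAgent<T>(options: {
    prompt: string;
    schema: object;
    model?: "opus" | "sonnet" | "haiku";
  }): Promise<T>;
}

// Hypothetical listener: returns true when the email was archived.
async function archiveNewsletter(email: Email, context: ArchiverContext): Promise<boolean> {
  const { isNewsletter } = await context.callAgent<{ isNewsletter: boolean }>({
    prompt: `Is this a newsletter?\nFrom: ${email.from}\nSubject: ${email.subject}`,
    schema: {
      type: "object",
      properties: { isNewsletter: { type: "boolean" } },
      required: ["isNewsletter"],
    },
    model: "haiku", // assumed to be enough for a yes/no question
  });
  if (!isNewsletter) return false;

  // Label and mark as read first, then archive as the final step.
  await context.addLabel(email.messageId, "Newsletter");
  await context.markAsRead(email.messageId);
  await context.archiveEmail(email.messageId);
  return true;
}
```

Nothing in the `callAgent<T>` signature ties `T` to `schema`, so the compiler will not catch a mismatch between them; keeping the two side by side makes drift easier to spot.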

## Use Cases

This pattern enables email automation that pairs an AI judgment with a code-driven action:

- **Smart categorization**: AI determines the category, code applies labels
- **Sentiment analysis**: AI detects urgency, code prioritizes the email
- **Content extraction**: AI extracts structured data (invoices, dates)
- **Decision routing**: AI classifies the email, code forwards it to the right team
- **Summarization**: AI summarizes threads, code stores the summaries in the database
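
Decision routing could be sketched as follows. Since the `ListenerContext` methods listed above include no forwarding call, this version swaps in labeling plus `notify()`; the `routeEmail` function, the team names, the label names, and the fallback label are hypothetical.

```typescript
interface Email {
  messageId: string;
  subject: string;
  body: string;
}

// The subset of ListenerContext that this listener uses.
interface RoutingContext {
  addLabel(emailId: string, label: string): Promise<void>;
  notify(message: string): Promise<void>;
  callAgent<T>(options: { prompt: string; schema: object }): Promise<T>;
}

// Hypothetical allowlist: code, not the AI, decides which labels exist.
const TEAM_LABELS = new Map<string, string>([
  ["billing", "Team/Billing"],
  ["support", "Team/Support"],
]);

// Hypothetical listener: returns the label it applied.
async function routeEmail(email: Email, context: RoutingContext): Promise<string> {
  const { team } = await context.callAgent<{ team: string }>({
    prompt: `Which team should handle this?\nSubject: ${email.subject}\nBody: ${email.body}`,
    schema: {
      type: "object",
      properties: {
        // "other" lets the AI decline instead of forcing a bad match.
        team: { type: "string", enum: Array.from(TEAM_LABELS.keys()).concat("other") },
      },
      required: ["team"],
    },
  });

  // Anything outside the allowlist falls back to manual review.
  const label = TEAM_LABELS.get(team) ?? "Needs Review";
  await context.addLabel(email.messageId, label);
  await context.notify(`"${email.subject}" routed to ${label}`);
  return label;
}
```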

The key insight: keep control flow in code and delegate judgment calls to AI.
